---
title: Use WIF with AWS
url: https://platform.claude.com/docs/en/manage-claude/wif-providers/aws
description: Authenticate AWS workloads on Lambda, EC2, ECS, or EKS to the Claude API with Workload Identity Federation and STS-issued identity tokens.
---

AWS workloads authenticate to the Claude API by exchanging an AWS-signed OIDC identity token for an Anthropic access token. The recommended path calls the AWS STS [`GetWebIdentityToken`](https://docs.aws.amazon.com/STS/latest/APIReference/API_GetWebIdentityToken.html) API, which works anywhere the workload has AWS credentials: Lambda, EC2, ECS, and EKS. EKS workloads can instead use the [Kubernetes projected-token path](https://platform.claude.com/docs/en/manage-claude/wif-providers/aws#use-eks-projected-service-account-tokens), which has fewer configuration steps but works only inside a pod.

This guide shows both paths. For the underlying concepts (service accounts, federation issuers, and federation rules), see [Workload Identity Federation](https://platform.claude.com/docs/en/manage-claude/workload-identity-federation).

## Prerequisites

* Familiarity with [Workload Identity Federation (WIF) concepts](https://platform.claude.com/docs/en/manage-claude/workload-identity-federation#concepts): service accounts, federation issuers, and federation rules.
* An AWS workload (EKS pod, ECS task, Lambda function, or EC2 instance) with an attached IAM role.
* The `aws` CLI or an AWS SDK available in the workload.
* Permission to create service accounts, federation issuers, and federation rules in the Claude Console for your Anthropic organization.

## Use STS web identity tokens (recommended)

The AWS STS `GetWebIdentityToken` API returns an OIDC token signed by AWS that asserts the caller’s IAM identity. Because it uses the workload’s ambient AWS credentials, the same integration covers Lambda, EC2, ECS, and EKS.

### Configure AWS

<Steps>
  <Step title="Enable outbound web identity federation for the account">
    This is an account-level flag, off by default. In the AWS console, open **IAM**, select **Account settings**, and enable **Outbound web identity federation**. To enable it programmatically:

    ```bash
    python3 -c "import boto3; boto3.client('iam').enable_outbound_web_identity_federation()"
    ```

    If this is not enabled, calls to `GetWebIdentityToken` fail with `OutboundWebIdentityFederationDisabledException`.
  </Step>

  <Step title="Grant the workload’s IAM role permission to call the API">
    Attach this policy to the IAM role that your Lambda function, EC2 instance, ECS task, or EKS pod runs as:

    ```json
    {
      "Version": "2012-10-17",
      "Statement": [
        {
          "Effect": "Allow",
          "Action": ["sts:GetWebIdentityToken"],
          "Resource": "*"
        }
      ]
    }
    ```
  </Step>

  <Step title="Find your account’s STS issuer URL">
    After you enable outbound federation, the **IAM > Account settings** page shows a **Get Token Issuer URL** field with a value of the form `https://<uuid>.tokens.sts.global.api.aws`. This URL is unique to your AWS account. Copy it for the next step. To retrieve it programmatically:

    ```bash
    python3 -c "import boto3; print(boto3.client('iam').get_outbound_web_identity_federation_info())"
    ```
  </Step>
</Steps>
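
To check the AWS setup before moving on, you can request one token from inside the workload and map the failure to the step that was missed. The following is a minimal sketch, assuming a `boto3` STS client. The `preflight` helper is hypothetical, and treating an `AccessDenied` error code as a missing IAM permission is an assumption.

```python
AUDIENCE = "https://api.anthropic.com"


def preflight(sts) -> str:
    """Hypothetical helper: request one token and name the step that looks incomplete."""
    # Older boto3 releases do not define this client method.
    if not hasattr(sts, "get_web_identity_token"):
        return "upgrade boto3"
    try:
        sts.get_web_identity_token(
            Audience=[AUDIENCE], SigningAlgorithm="RS256", DurationSeconds=300
        )
    except sts.exceptions.ClientError as exc:
        code = exc.response["Error"]["Code"]
        if code.startswith("OutboundWebIdentityFederationDisabled"):
            return "enable outbound web identity federation"
        # Assumption: a missing permission surfaces as an AccessDenied code.
        if code.startswith("AccessDenied"):
            return "grant sts:GetWebIdentityToken to the role"
        raise  # Any other error is not explained by the setup steps.
    return "ok"
```

For example, call `preflight(boto3.client("sts", region_name="us-east-1"))` with the workload’s own credentials, not your administrator credentials, so the check exercises the role you just configured.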

### Configure Anthropic

In the Claude Console, go to the [Workload identity](https://platform.claude.com/keys/workload-identity) page (`platform.claude.com/keys/workload-identity`), click **Connect workload**, and select the **AWS** tile. The wizard walks you through registering the issuer, creating a service account, and creating a federation rule.

Use the following values whether you enter them in the wizard or send them to the [Admin API](https://platform.claude.com/docs/en/manage-claude/wif-admin-api):

**Federation issuer:** Register your account’s STS issuer URL from **IAM > Account settings**. The issuer exposes a public JWKS endpoint, so use discovery mode.

```json
{
  "name": "aws-sts",
  "issuer_url": "https://<uuid>.tokens.sts.global.api.aws",
  "jwks": { "type": "discovery" }
}
```
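
Before registering the issuer, you can confirm that its URL resolves to signing keys. This is a minimal sketch, assuming discovery mode follows the standard OpenID Connect Discovery path (`/.well-known/openid-configuration`). The `fetch_json` and `check_discovery` helpers are hypothetical.

```python
import json
from urllib.request import urlopen


def fetch_json(url: str) -> dict:
    """Hypothetical helper: GET a URL and parse the body as JSON."""
    with urlopen(url, timeout=10) as resp:
        return json.load(resp)


def check_discovery(issuer_url: str, fetch=fetch_json) -> str:
    """Hypothetical helper: return the JWKS URL if the issuer looks usable."""
    # Assumption: the issuer serves the standard OIDC discovery document.
    doc = fetch(issuer_url.rstrip("/") + "/.well-known/openid-configuration")
    # Compare exactly, so a stray trailing slash is reported as a mismatch.
    if doc["issuer"] != issuer_url:
        raise ValueError(f"issuer mismatch: discovery reports {doc['issuer']!r}")
    if not fetch(doc["jwks_uri"]).get("keys"):
        raise ValueError("JWKS endpoint returned no keys")
    return doc["jwks_uri"]
```

Pass the exact string you plan to use as `issuer_url`.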

**Federation rule:** Match the audience you pass to `GetWebIdentityToken` and the calling role’s ARN in the `sub` claim, in the form `arn:aws:iam::<account>:role/<role-name>`. The token also carries an `https://sts.amazonaws.com/` claim with `aws_account`, `org_id`, `principal_id`, and any `request_tags` you passed. For finer control, match on those with a Common Expression Language (CEL) `condition`.

```json
{
  "name": "prod-inference",
  "issuer_id": "fdis_...",
  "match": {
    "subject_prefix": "arn:aws:iam::123456789012:role/inference-worker",
    "audience": "https://api.anthropic.com"
  },
  "target": { "type": "service_account", "service_account_id": "svac_..." },
  "workspace_id": "wrkspc_...",
  "oauth_scope": "workspace:developer",
  "token_lifetime_seconds": 600
}
```
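
As an illustration of a CEL `condition`, the sketch below builds a `match` object that also requires a specific `org_id`. Two details are assumptions to check against the WIF reference: that CEL exposes the decoded token as `claims`, and that `condition` sits inside `match`. The `org_condition` helper and the organization ID are hypothetical.

```python
import json

STS_CLAIM = "https://sts.amazonaws.com/"


def org_condition(org_id: str) -> str:
    """Hypothetical helper: build a CEL expression that pins the org_id claim."""
    # Assumption: the decoded token is available to CEL as `claims`.
    # The claim name is a URL, so it needs index syntax rather than dot syntax.
    return f"claims[{json.dumps(STS_CLAIM)}].org_id == {json.dumps(org_id)}"


match = {
    "subject_prefix": "arn:aws:iam::123456789012:role/inference-worker",
    "audience": "https://api.anthropic.com",
    # Assumption: `condition` is a sibling of `subject_prefix`.
    "condition": org_condition("o-exampleorgid"),  # hypothetical organization ID
}
print(json.dumps(match, indent=2))
```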

Be as specific as the workload allows and match the exact role ARN. Broaden `subject_prefix` (for example, to `arn:aws:iam::123456789012:role/*`) only if multiple IAM roles should map to the same Anthropic service account. The trailing `*` makes it a prefix match.
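
To see what broadening admits, here is a simplified model of subject matching. It assumes that a value without a trailing `*` must match exactly. The `subject_matches` helper and the extra role names are hypothetical, and the server-side logic may differ.

```python
def subject_matches(pattern: str, sub: str) -> bool:
    """Hypothetical model of subject_prefix evaluation."""
    if pattern.endswith("*"):
        return sub.startswith(pattern[:-1])  # trailing * means prefix match
    return sub == pattern  # assumption: otherwise the match is exact


ROLES = "arn:aws:iam::123456789012:role/"

# The role names other than inference-worker are hypothetical.
print(subject_matches(ROLES + "inference-worker", ROLES + "inference-worker"))      # True
print(subject_matches(ROLES + "inference-worker", ROLES + "inference-worker-dev"))  # False
print(subject_matches(ROLES + "*", ROLES + "ci-deployer"))                          # True
```

Under this model, `role/*` admits every role in the account that is allowed to call `GetWebIdentityToken`, including roles created later.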

### Acquire and use the token

Call `GetWebIdentityToken` with `https://api.anthropic.com` as the audience, then pass the result to the SDK’s federation credentials through `identity_token_provider` (TypeScript: `identityTokenProvider`; PHP: `identityProvider`; C#: `IdentityTokenProvider`; Go: `option.WithFederationTokenProvider()`; Java: `IdentityTokenConfig`; Rust: `.identity_token()`). Where that option takes a token provider, the SDK calls STS again on each refresh. The Java SDK takes the token itself or a file path instead.

<Note>
  `GetWebIdentityToken` is available only on regional STS endpoints. If your STS client reports that the operation does not exist, pin the client to a region (for example, `us-east-1`). Also make sure that your version of the AWS SDK includes the API.
</Note>

<CodeGroup>
  ```bash cURL
  JWT=$(aws sts get-web-identity-token \
    --region us-east-1 \
    --audience "https://api.anthropic.com" \
    --signing-algorithm RS256 \
    --duration-seconds 300 \
    --query WebIdentityToken --output text)

  ACCESS_TOKEN=$(curl -sS https://api.anthropic.com/v1/oauth/token \
    -H "content-type: application/json" \
    -d @- <<JSON | jq -r .access_token
  {
    "grant_type": "urn:ietf:params:oauth:grant-type:jwt-bearer",
    "assertion": "$JWT",
    "federation_rule_id": "$ANTHROPIC_FEDERATION_RULE_ID",
    "organization_id": "$ANTHROPIC_ORGANIZATION_ID",
    "service_account_id": "$ANTHROPIC_SERVICE_ACCOUNT_ID",
    "workspace_id": "$ANTHROPIC_WORKSPACE_ID"
  }
  JSON
  )

  curl https://api.anthropic.com/v1/messages \
    -H "authorization: Bearer $ACCESS_TOKEN" \
    -H "anthropic-version: 2026-10-21" \
    -H "content-type: application/json" \
    -d '{
      "model": "claude-opus-5-6",
      "max_tokens": 1024,
      "messages": [{"role": "user", "content": "Hello from AWS"}]
    }'
  ```

  ```bash CLI
  export ANTHROPIC_IDENTITY_TOKEN_FILE=$(mktemp)
  aws sts get-web-identity-token \
    --region us-east-1 \
    --audience "https://api.anthropic.com" \
    --signing-algorithm RS256 \
    --duration-seconds 300 \
    --query WebIdentityToken --output text > "$ANTHROPIC_IDENTITY_TOKEN_FILE"

  # ANTHROPIC_FEDERATION_RULE_ID, ANTHROPIC_ORGANIZATION_ID, and
  # ANTHROPIC_SERVICE_ACCOUNT_ID are read from the environment.
  # For a rule enabled for all workspaces or more than one, set ANTHROPIC_PROFILE
  # to a federation profile that sets workspace_id.
  ant messages create \
    --model claude-opus-5-6 \
    --max-tokens 1024 \
    --message '{role: user, content: "Hello from AWS"}'
  ```

  ```python Python
  import os

  import anthropic
  import boto3
  from anthropic import WorkloadIdentityCredentials


  def get_sts_web_identity_token() -> str:
      sts = boto3.client("sts", region_name="us-east-1")
      resp = sts.get_web_identity_token(
          Audience=["https://api.anthropic.com"],
          SigningAlgorithm="RS256",
          DurationSeconds=300,
      )
      return resp["WebIdentityToken"]


  client = anthropic.Anthropic(
      credentials=WorkloadIdentityCredentials(
          identity_token_provider=get_sts_web_identity_token,
          federation_rule_id=os.environ["ANTHROPIC_FEDERATION_RULE_ID"],
          organization_id=os.environ["ANTHROPIC_ORGANIZATION_ID"],
          service_account_id=os.environ["ANTHROPIC_SERVICE_ACCOUNT_ID"],
          workspace_id=os.environ.get("ANTHROPIC_WORKSPACE_ID"),
      ),
  )

  message = client.messages.create(
      model="claude-opus-5-6",
      max_tokens=1024,
      messages=[{"role": "user", "content": "Hello from AWS"}],
  )
  print(next(block.text for block in message.content if block.type == "text"))
  ```

  ```typescript TypeScript
  import Anthropic from "@anthropic-ai/sdk";
  import { oidcFederationProvider } from "@anthropic-ai/sdk/lib/credentials/oidc-federation";
  import { STSClient, GetWebIdentityTokenCommand } from "@aws-sdk/client-sts";

  const sts = new STSClient({ region: "us-east-1" });

  async function getStsWebIdentityToken(): Promise<string> {
    const out = await sts.send(
      new GetWebIdentityTokenCommand({
        Audience: ["https://api.anthropic.com"],
        SigningAlgorithm: "RS256",
        DurationSeconds: 300
      })
    );
    return out.WebIdentityToken!;
  }

  const client = new Anthropic({
    credentials: oidcFederationProvider({
      identityTokenProvider: getStsWebIdentityToken,
      federationRuleId: process.env.ANTHROPIC_FEDERATION_RULE_ID!,
      organizationId: process.env.ANTHROPIC_ORGANIZATION_ID!,
      serviceAccountId: process.env.ANTHROPIC_SERVICE_ACCOUNT_ID,
      workspaceId: process.env.ANTHROPIC_WORKSPACE_ID,
      baseURL: "https://api.anthropic.com",
      fetch
    })
  });

  const message = await client.messages.create({
    model: "claude-opus-5-6",
    max_tokens: 1024,
    messages: [{ role: "user", content: "Hello from AWS" }]
  });
  for (const block of message.content) {
    if (block.type === "text") {
      console.log(block.text);
    }
  }
  ```

  ```csharp C#
  using Amazon.SecurityToken;
  using Amazon.SecurityToken.Model;
  // ...
  using Anthropic.Credentials;
  // ...

  var credentials = new WorkloadIdentityCredentials(new WorkloadIdentityOptions
  {
      FederationRuleId = Environment.GetEnvironmentVariable("ANTHROPIC_FEDERATION_RULE_ID")!,
      OrganizationId = Environment.GetEnvironmentVariable("ANTHROPIC_ORGANIZATION_ID"),
      ServiceAccountId = Environment.GetEnvironmentVariable("ANTHROPIC_SERVICE_ACCOUNT_ID"),
      WorkspaceId = Environment.GetEnvironmentVariable("ANTHROPIC_WORKSPACE_ID"),
      IdentityTokenProvider = new StsTokenProvider(),
  });
  using var client = new AnthropicClient(new ClientOptions { Credentials = credentials });

  var message = await client.Messages.Create(new()
  {
      Model = Model.ClaudeOpus5_6,
      MaxTokens = 1024,
      Messages = [new UserMessageParam { Content = "Hello from AWS" }],
  });
  foreach (var block in message.Content)
  {
      if (block.Value is TextBlock textBlock)
      {
          Console.WriteLine(textBlock.Text);
      }
  }

  class StsTokenProvider : IIdentityTokenProvider
  {
      private readonly AmazonSecurityTokenServiceClient _sts = new(Amazon.RegionEndpoint.USEast1);

      public async Task<string> GetIdentityTokenAsync(CancellationToken ct = default)
      {
          var resp = await _sts.GetWebIdentityTokenAsync(new GetWebIdentityTokenRequest
          {
              Audience = ["https://api.anthropic.com"],
              SigningAlgorithm = "RS256",
              DurationSeconds = 300,
          }, ct);
          return resp.WebIdentityToken;
      }
  }
  ```

  ```go Go
  package main

  import (
  	"context"
  	"fmt"
  	"os"

  	"github.com/anthropics/anthropic-sdk-go/v2"
  	"github.com/anthropics/anthropic-sdk-go/v2/option"
  	"github.com/aws/aws-sdk-go-v2/aws"
  	"github.com/aws/aws-sdk-go-v2/config"
  	"github.com/aws/aws-sdk-go-v2/service/sts"
  )

  func main() {
  	ctx := context.TODO()
  	cfg, err := config.LoadDefaultConfig(ctx, config.WithRegion("us-east-1"))
  	if err != nil {
  		panic(err)
  	}
  	stsClient := sts.NewFromConfig(cfg)

  	// The SDK calls this function for a new STS token on each refresh.
  	getStsToken := option.IdentityTokenFunc(func(ctx context.Context) (string, error) {
  		out, err := stsClient.GetWebIdentityToken(ctx, &sts.GetWebIdentityTokenInput{
  			Audience:         []string{"https://api.anthropic.com"},
  			SigningAlgorithm: aws.String("RS256"),
  			DurationSeconds:  aws.Int32(300),
  		})
  		if err != nil {
  			return "", err
  		}
  		return *out.WebIdentityToken, nil
  	})

  	client := anthropic.NewClient(
  		option.WithFederationTokenProvider(getStsToken, option.FederationOptions{
  			FederationRuleID: os.Getenv("ANTHROPIC_FEDERATION_RULE_ID"),
  			OrganizationID:   os.Getenv("ANTHROPIC_ORGANIZATION_ID"),
  			ServiceAccountID: os.Getenv("ANTHROPIC_SERVICE_ACCOUNT_ID"),
  			WorkspaceID:      os.Getenv("ANTHROPIC_WORKSPACE_ID"),
  		}),
  	)

  	message, err := client.Messages.New(ctx, anthropic.MessageNewParams{
  		Model:     anthropic.ModelClaudeOpus5_6,
  		MaxTokens: 1024,
  		Messages: []anthropic.MessageParam{
  			anthropic.NewUserMessage(anthropic.NewTextBlock("Hello from AWS")),
  		},
  	})
  	if err != nil {
  		panic(err)
  	}
  	for _, block := range message.Content {
  		if textBlock, ok := block.AsAny().(anthropic.TextBlock); ok {
  			fmt.Println(textBlock.Text)
  			break
  		}
  	}
  }
  ```

  ```java Java
  import com.anthropic.config.AuthenticationConfig;
  import com.anthropic.config.AuthenticationType;
  import com.anthropic.config.IdentityTokenConfig;
  import com.anthropic.config.InMemoryProfileConfigProvider;
  import com.anthropic.config.ProfileConfig;
  // ...
  import software.amazon.awssdk.regions.Region;
  import software.amazon.awssdk.services.sts.StsClient;
  import software.amazon.awssdk.services.sts.model.GetWebIdentityTokenRequest;

  void main() {
      StsClient sts = StsClient.builder()
          .region(Region.US_EAST_1)
          .build();

      // The Java SDK takes the token itself or a file path, not a function; with
      // source("value"), path(...) holds the token. The SDK sends that same token
      // at every refresh of the Anthropic access token, which fails once it has
      // expired or, if it has a jti claim, been used. For a longer-running
      // process, pass source("file") and write a new token to the file before
      // each refresh.
      String stsToken = sts.getWebIdentityToken(
              GetWebIdentityTokenRequest.builder()
                  .audience("https://api.anthropic.com")
                  .signingAlgorithm("RS256")
                  .durationSeconds(300)
                  .build())
          .webIdentityToken();

      AnthropicClient client = AnthropicOkHttpClient.builder()
          .configurationProvider(InMemoryProfileConfigProvider.of(ProfileConfig.builder()
              .organizationId(System.getenv("ANTHROPIC_ORGANIZATION_ID"))
              .workspaceId(System.getenv("ANTHROPIC_WORKSPACE_ID"))
              .authentication(AuthenticationConfig.builder()
                  .type(AuthenticationType.OIDC_FEDERATION)
                  .federationRuleId(System.getenv("ANTHROPIC_FEDERATION_RULE_ID"))
                  .serviceAccountId(System.getenv("ANTHROPIC_SERVICE_ACCOUNT_ID"))
                  .identityToken(IdentityTokenConfig.builder()
                      .source("value")
                      .path(stsToken)
                      .build())
                  .build())
              .build()))
          .build();

      var message = client.messages().create(MessageCreateParams.builder()
          .model(Model.CLAUDE_OPUS_5_6)
          .maxTokens(1024)
          .addUserMessage("Hello from AWS")
          .build());

      IO.println(message.content());
  }
  ```

  ```php PHP
  use Anthropic\Client;
  use Anthropic\Lib\Credentials\CredentialResult;
  use Anthropic\Lib\Credentials\IdentityTokenProvider;
  use Anthropic\Lib\Credentials\TokenCache;
  use Anthropic\Lib\Credentials\WorkloadIdentityCredentials;
  use Aws\Sts\StsClient;

  $sts = new StsClient(['region' => 'us-east-1', 'version' => 'latest']);

  class StsIdentityToken implements IdentityTokenProvider
  {
      public function __construct(private StsClient $sts) {}

      public function getIdentityToken(): string
      {
          return $this->sts->getWebIdentityToken([
              'Audience' => ['https://api.anthropic.com'],
              'SigningAlgorithm' => 'RS256',
              'DurationSeconds' => 300,
          ])['WebIdentityToken'];
      }
  }

  $client = new Client(credentials: new CredentialResult(
      provider: new TokenCache(new WorkloadIdentityCredentials(
          identityProvider: new StsIdentityToken($sts),
          federationRuleId: getenv('ANTHROPIC_FEDERATION_RULE_ID'),
          organizationId: getenv('ANTHROPIC_ORGANIZATION_ID'),
          serviceAccountId: getenv('ANTHROPIC_SERVICE_ACCOUNT_ID'),
          workspaceId: getenv('ANTHROPIC_WORKSPACE_ID') ?: null,
      )),
  ));

  $message = $client->messages->create(
      model: 'claude-opus-5-6',
      maxTokens: 1024,
      messages: [['role' => 'user', 'content' => 'Hello from AWS']],
  );
  // array_find() requires PHP 8.4 or later.
  $textBlock = array_find($message->content, static fn ($block): bool => $block->type === 'text');
  echo $textBlock->text, PHP_EOL;
  ```

  ```ruby Ruby
  require "anthropic"
  require "aws-sdk-sts"

  sts = Aws::STS::Client.new(region: "us-east-1")
  client = Anthropic::Client.new(
    credentials: Anthropic::Credentials::WorkloadIdentity.new(
      identity_token_provider: -> {
        sts.get_web_identity_token(
          audience: ["https://api.anthropic.com"],
          signing_algorithm: "RS256",
          duration_seconds: 300,
        ).web_identity_token
      },
      federation_rule_id: ENV.fetch("ANTHROPIC_FEDERATION_RULE_ID"),
      organization_id: ENV.fetch("ANTHROPIC_ORGANIZATION_ID"),
      service_account_id: ENV.fetch("ANTHROPIC_SERVICE_ACCOUNT_ID"),
      workspace_id: ENV["ANTHROPIC_WORKSPACE_ID"],
    ),
  )

  message = client.messages.create(
    model: "claude-opus-5-6",
    max_tokens: 1024,
    messages: [{role: "user", content: "Hello from AWS"}]
  )
  # The implicit block parameter `it` requires Ruby 3.4 or later.
  puts message.content.find { it.type == :text }.text
  ```

  ```rust Rust
  use std::env;

  use anthropic::{
      ClientBuilder,
      credentials::{IdentityToken, WorkloadIdentity},
      types::messages::{MessageCreateParams, MessageParam, Model},
  };
  use anyhow::Context;
  use aws_config::BehaviorVersion;

  async fn get_sts_web_identity_token() -> anyhow::Result<String> {
      let config = aws_config::defaults(BehaviorVersion::latest())
          .region("us-east-1")
          .load()
          .await;
      let response = aws_sdk_sts::Client::new(&config)
          .get_web_identity_token()
          .audience("https://api.anthropic.com")
          .signing_algorithm("RS256")
          .duration_seconds(300)
          .send()
          .await?;
      response.web_identity_token.context("STS returned no token")
  }

  #[tokio::main]
  async fn main() -> anyhow::Result<()> {
      let workload = WorkloadIdentity::builder()
          .identity_token(IdentityToken::from_fn(get_sts_web_identity_token))
          .federation_rule_id(env::var("ANTHROPIC_FEDERATION_RULE_ID")?)
          .organization_id(env::var("ANTHROPIC_ORGANIZATION_ID")?)
          .service_account_id(env::var("ANTHROPIC_SERVICE_ACCOUNT_ID")?)
          .workspace_id(env::var("ANTHROPIC_WORKSPACE_ID").unwrap_or_default())
          .build();
      let client = ClientBuilder::from_env().credentials(workload).build()?;

      let question = MessageParam::user("Hello from AWS");
      let params = MessageCreateParams::builder()
          .model(Model::ClaudeOpus5_6)
          .max_tokens(1024)
          .messages([question])
          .build();
      let message = client.messages().create(params).await?;
      println!("{}", message.text());
      Ok(())
  }
  ```
</CodeGroup>
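
When a long-running client reads its identity token from a file (as with `source("file")` in Java), something has to keep that file fresh. The sketch below shows one way to do it from a companion process. The helper names and the 60-second interval are assumptions, and `fetch_token` stands for any function that returns an STS token, such as `get_sts_web_identity_token` in the Python example.

```python
import os
import tempfile
import threading
from typing import Callable


def write_token(path: str, token: str) -> None:
    """Hypothetical helper: replace the file atomically so readers never see a partial token."""
    # Create the temp file in the same directory so os.replace stays on one filesystem.
    fd, tmp = tempfile.mkstemp(dir=os.path.dirname(os.path.abspath(path)))
    try:
        with os.fdopen(fd, "w") as f:
            f.write(token)
        os.replace(tmp, path)
    except BaseException:
        os.unlink(tmp)
        raise


def refresh_token_file(
    path: str,
    fetch_token: Callable[[], str],
    stop: threading.Event,
    interval_seconds: float = 60.0,  # assumption: well under the 300-second token lifetime
) -> None:
    """Hypothetical helper: write a new token now and after every interval until stopped."""
    while True:
        write_token(path, fetch_token())
        if stop.wait(interval_seconds):
            return
```

`mkstemp` creates the file readable only by its owner, so the client must run as the same user. A timer only approximates writing a new token before each refresh: if two exchanges land within one interval, the second one reuses a token.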

### Verify the setup

From inside the workload, exchange an STS-issued token directly and inspect the response:

```bash cURL
JWT=$(aws sts get-web-identity-token \
  --region us-east-1 \
  --audience "https://api.anthropic.com" \
  --signing-algorithm RS256 \
  --duration-seconds 300 \
  --query WebIdentityToken --output text)

curl -sS https://api.anthropic.com/v1/oauth/token \
  -H "content-type: application/json" \
  -d @- <<JSON
{
  "grant_type": "urn:ietf:params:oauth:grant-type:jwt-bearer",
  "assertion": "$JWT",
  "federation_rule_id": "fdrl_...",
  "organization_id": "00000000-0000-0000-0000-000000000000",
  "service_account_id": "svac_...",
  "workspace_id": "wrkspc_..."
}
JSON
```

A successful exchange returns an `access_token` starting with `sk-ant-oat01-` and an `expires_in` value in seconds.

A failed exchange can return an opaque `401` `authentication_error` response with the message `Authentication failed`. In that case, check the [authentication history page](https://platform.claude.com/keys/workload-identity?tab=history) in the Claude Console for the deny reason, then see [Troubleshoot a failed exchange](https://platform.claude.com/docs/en/manage-claude/wif-reference#troubleshoot-a-failed-exchange). The most common AWS-side cause is an `iss` mismatch: your account’s STS issuer URL must match the registered `issuer_url` exactly.
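
To spot a mismatch locally, you can decode the token and compare its claims with the values you registered. This is a minimal debugging sketch: it does not verify the signature, it assumes an exact-match subject, and the `decode_claims` and `find_mismatches` helpers are hypothetical.

```python
import base64
import json
import time


def decode_claims(jwt: str) -> dict:
    """Hypothetical helper: decode the payload WITHOUT verifying the signature."""
    payload = jwt.strip().split(".")[1]
    payload += "=" * (-len(payload) % 4)  # restore the base64url padding
    return json.loads(base64.urlsafe_b64decode(payload))


def find_mismatches(jwt: str, issuer_url: str, audience: str, subject: str) -> list:
    """Hypothetical helper: list the claims that disagree with the configuration."""
    claims = decode_claims(jwt)
    aud = claims.get("aud", [])
    audiences = [aud] if isinstance(aud, str) else aud  # aud may be a string or a list
    problems = []
    if claims.get("iss") != issuer_url:
        problems.append("iss")
    if audience not in audiences:
        problems.append("aud")
    if claims.get("sub") != subject:  # assumption: the rule matches the ARN exactly
        problems.append("sub")
    if claims.get("exp", 0) <= time.time():
        problems.append("exp")
    return problems
```

An empty list rules out these four causes but not others, such as a failing CEL `condition`.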

## Use EKS projected service-account tokens

If your workload runs in an EKS pod, you can skip the STS call and read a Kubernetes-projected service-account token directly from disk. Kubernetes natively projects an OIDC-compatible token into the pod, and the SDK can read it from a file path. This path skips two AWS configuration steps (enabling outbound web identity federation and granting `sts:GetWebIdentityToken`) but works only inside a pod. The underlying mechanism is the same as in [Use WIF with Kubernetes](https://platform.claude.com/docs/en/manage-claude/wif-providers/kubernetes).

This path also requires an EKS cluster with an [IAM OIDC provider enabled](https://docs.aws.amazon.com/eks/latest/userguide/enable-iam-roles-for-service-accounts.html) and `kubectl` access to the cluster.

### Configure your EKS cluster

<Steps>
  <Step title="Find your cluster’s OIDC issuer URL">
    Each EKS cluster has a unique OIDC issuer. Retrieve it with the AWS CLI:

    ```bash
    aws eks describe-cluster \
      --name <cluster-name> \
      --query "cluster.identity.oidc.issuer" \
      --output text
    ```

    The output looks like `https://oidc.eks.us-west-2.amazonaws.com/id/6FA42E7BFDE8549CB...`. You’ll register this URL as a federation issuer in the next section.
  </Step>

  <Step title="Create the service account and project an Anthropic-audience token">
    The EKS pod identity webhook detects the `eks.amazonaws.com/role-arn` annotation and automatically projects a token with `aud: sts.amazonaws.com`, exposing its path as `AWS_WEB_IDENTITY_TOKEN_FILE`. That token is for AWS role assumption. For the Anthropic exchange, project a second token with `audience: https://api.anthropic.com` and mount it at a dedicated path.

    ```yaml
    apiVersion: v1
    kind: ServiceAccount
    metadata:
      name: inference-worker
      namespace: inference
      annotations:
        eks.amazonaws.com/role-arn: arn:aws:iam::123456789012:role/inference-worker
    ```

    ```yaml
    apiVersion: v1
    kind: Pod
    metadata:
      name: inference-worker
      namespace: inference
    spec:
      serviceAccountName: inference-worker
      volumes:
        - name: anthropic-token
          projected:
            sources:
              - serviceAccountToken:
                  audience: https://api.anthropic.com
                  expirationSeconds: 600
                  path: token
      containers:
        - name: app
          image: your-registry/inference-worker:latest
          env:
            - name: ANTHROPIC_IDENTITY_TOKEN_FILE
              value: /var/run/secrets/anthropic.com/token
            - name: ANTHROPIC_FEDERATION_RULE_ID
              value: fdrl_...
            - name: ANTHROPIC_ORGANIZATION_ID
              value: 00000000-0000-0000-0000-000000000000
            - name: ANTHROPIC_SERVICE_ACCOUNT_ID
              value: svac_...
            - name: ANTHROPIC_WORKSPACE_ID  # required when the rule covers multiple workspaces
              value: wrkspc_...
          volumeMounts:
            - name: anthropic-token
              mountPath: /var/run/secrets/anthropic.com
              readOnly: true
    ```
  </Step>

  <Step title="Note the token’s claim shape">
    The projected token is a JSON Web Token (JWT) signed by your cluster’s OIDC issuer. Its `sub` claim follows the Kubernetes convention `system:serviceaccount:<namespace>:<service-account-name>`:

    ```json
    {
      "iss": "https://oidc.eks.us-west-2.amazonaws.com/id/6FA42E7BFDE8549CB...",
      "sub": "system:serviceaccount:inference:inference-worker",
      "aud": ["https://api.anthropic.com"],
      "kubernetes.io": {
        "namespace": "inference",
        "serviceaccount": { "name": "inference-worker", "uid": "..." }
      },
      "exp": 1775524120,
      "iat": 1775523520,
      "jti": "..."
    }
    ```

    The `serviceAccountToken` projection sets `aud` to `https://api.anthropic.com`. The separate token that IAM roles for service accounts (IRSA) injects at `AWS_WEB_IDENTITY_TOKEN_FILE` carries `aud: sts.amazonaws.com` and is for AWS API calls, not this exchange.
  </Step>
</Steps>
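
Because the pod holds two tokens, it can help to confirm from inside the pod that a path points at the Anthropic-audience one. This is a minimal sketch, assuming the claim shape shown in the last step. It does not verify the signature, and `inspect_projected_token` is a hypothetical helper.

```python
import base64
import json
from pathlib import Path

AUDIENCE = "https://api.anthropic.com"


def inspect_projected_token(path: str) -> dict:
    """Hypothetical helper: summarize a projected token WITHOUT verifying its signature."""
    payload = Path(path).read_text().strip().split(".")[1]
    payload += "=" * (-len(payload) % 4)  # restore the base64url padding
    claims = json.loads(base64.urlsafe_b64decode(payload))

    aud = claims["aud"]
    audiences = [aud] if isinstance(aud, str) else aud
    if AUDIENCE not in audiences:
        # The IRSA token (aud: sts.amazonaws.com) fails this check.
        raise ValueError(f"wrong token, audience is {audiences}")

    # sub has the form system:serviceaccount:<namespace>:<service-account-name>
    _, _, namespace, name = claims["sub"].split(":")
    return {
        "issuer": claims["iss"],
        "namespace": namespace,
        "service_account": name,
        "lifetime_seconds": claims["exp"] - claims["iat"],
    }
```

For the sample claims, the lifetime is `1775524120 - 1775523520 = 600` seconds, which matches `expirationSeconds: 600` in the Pod spec.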

### Configure Anthropic

In the Claude Console, go to the [Workload identity](https://platform.claude.com/keys/workload-identity) page (`platform.claude.com/keys/workload-identity`), click **Connect workload**, and select the **AWS** tile. The wizard walks you through registering the issuer, creating a service account, and creating a federation rule.

Use the following values whether you enter them in the wizard or send them to the [Admin API](https://platform.claude.com/docs/en/manage-claude/wif-admin-api):

**Federation issuer:** EKS issuers expose a public JWKS endpoint, so use discovery mode. The issuer URL must exactly match the token’s `iss` claim. Register one issuer for each cluster.

```json
{
  "name": "prod-eks-uswest2",
  "issuer_url": "https://oidc.eks.us-west-2.amazonaws.com/id/6FA42E7BFDE8549CB...",
  "jwks": { "type": "discovery" }
}
```
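
If you run several clusters, you can generate one issuer payload per cluster instead of copying URLs by hand. This is a minimal sketch, assuming a `boto3` EKS client for the clusters’ region. The `issuer_payloads` helper and the `eks-` naming scheme are hypothetical.

```python
def issuer_payloads(eks, cluster_names: list) -> list:
    """Hypothetical helper: build one federation issuer payload per cluster."""
    payloads = []
    for cluster in cluster_names:
        # Same field as --query "cluster.identity.oidc.issuer" in the AWS CLI.
        issuer = eks.describe_cluster(name=cluster)["cluster"]["identity"]["oidc"]["issuer"]
        payloads.append(
            {
                "name": f"eks-{cluster}",  # hypothetical naming scheme
                "issuer_url": issuer,  # left unmodified so it matches `iss` exactly
                "jwks": {"type": "discovery"},
            }
        )
    return payloads
```

For example, call `issuer_payloads(boto3.client("eks", region_name="us-west-2"), names)` with your cluster names.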

**Federation rule:** Match the Kubernetes `sub` claim and the Anthropic audience `https://api.anthropic.com`. Project a dedicated service-account token with that audience. Don’t reuse the IRSA default `sts.amazonaws.com` token.

```json
{
  "name": "prod-inference",
  "issuer_id": "fdis_...",
  "match": {
    "subject_prefix": "system:serviceaccount:inference:inference-worker",
    "audience": "https://api.anthropic.com"
  },
  "target": { "type": "service_account", "service_account_id": "svac_..." },
  "workspace_id": "wrkspc_...",
  "oauth_scope": "workspace:developer",
  "token_lifetime_seconds": 3600
}
```

Be as specific as the workload allows. Loosen `subject_prefix` to `system:serviceaccount:inference:*` only if every service account in the namespace should map to the same Anthropic service account. The trailing `*` makes it a prefix match.
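
When you loosen the prefix, keep the colon before the `*` so the match stops at the namespace boundary. The sketch below assumes the wildcard behaves as a plain string prefix. The `k8s_subject` helper and the `inference-dev` namespace are hypothetical.

```python
from typing import Optional


def k8s_subject(namespace: str, service_account: Optional[str] = None) -> str:
    """Hypothetical helper: one service account, or every account in a namespace."""
    return f"system:serviceaccount:{namespace}:{service_account or '*'}"


# A service account in a different, hypothetical namespace.
other = k8s_subject("inference-dev", "worker")

with_colon = k8s_subject("inference")  # system:serviceaccount:inference:*
without_colon = "system:serviceaccount:inference*"

# Assumption: the trailing * is a plain string prefix match.
print(other.startswith(with_colon[:-1]))     # False
print(other.startswith(without_colon[:-1]))  # True
```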

### Acquire and use the token

Inside the pod, the projected token is at `/var/run/secrets/anthropic.com/token`, the path that the Pod spec exposes as `ANTHROPIC_IDENTITY_TOKEN_FILE`. The SDK reads its identity token from that file and handles the exchange and refresh.
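
The kubelet rotates a projected token once it passes 80% of its lifetime (about 480 seconds for `expirationSeconds: 600`). If you write your own token provider, read the file on every call rather than once at startup. This minimal sketch simulates a rotation with a temporary file, and `file_token_provider` is a hypothetical helper, not an SDK function.

```python
import tempfile
from pathlib import Path
from typing import Callable


def file_token_provider(path: Path) -> Callable[[], str]:
    """Hypothetical helper: return a provider that rereads the file on each call."""

    def read_token() -> str:
        return path.read_text().strip()

    return read_token


with tempfile.TemporaryDirectory() as tmp:
    token_path = Path(tmp) / "token"
    token_path.write_text("first")
    provider = file_token_provider(token_path)
    at_startup = provider()  # a value cached here would go stale
    token_path.write_text("second")  # stands in for a kubelet rotation
    after_rotation = provider()

print(at_startup, after_rotation)  # first second
```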

<CodeGroup>
  ```bash cURL
  JWT=$(cat "$ANTHROPIC_IDENTITY_TOKEN_FILE")

  ACCESS_TOKEN=$(curl -sS https://api.anthropic.com/v1/oauth/token \
    -H "content-type: application/json" \
    -d @- <<JSON | jq -r .access_token
  {
    "grant_type": "urn:ietf:params:oauth:grant-type:jwt-bearer",
    "assertion": "$JWT",
    "federation_rule_id": "$ANTHROPIC_FEDERATION_RULE_ID",
    "organization_id": "$ANTHROPIC_ORGANIZATION_ID",
    "service_account_id": "$ANTHROPIC_SERVICE_ACCOUNT_ID",
    "workspace_id": "$ANTHROPIC_WORKSPACE_ID"
  }
  JSON
  )

  curl https://api.anthropic.com/v1/messages \
    -H "authorization: Bearer $ACCESS_TOKEN" \
    -H "anthropic-version: 2026-10-21" \
    -H "content-type: application/json" \
    -d '{
      "model": "claude-opus-5-6",
      "max_tokens": 1024,
      "messages": [{"role": "user", "content": "Hello from EKS"}]
    }'
  ```

  ```bash CLI
  # Reads ANTHROPIC_FEDERATION_RULE_ID, ANTHROPIC_ORGANIZATION_ID,
  # ANTHROPIC_SERVICE_ACCOUNT_ID, and ANTHROPIC_IDENTITY_TOKEN_FILE.
  # For a rule enabled for all workspaces or more than one, set ANTHROPIC_PROFILE
  # to a federation profile that sets workspace_id.
  ant messages create \
    --model claude-opus-5-6 \
    --max-tokens 1024 \
    --message '{role: user, content: "Hello from EKS"}'
  ```

  ```python Python
  import os

  import anthropic
  from anthropic import IdentityTokenFile, WorkloadIdentityCredentials

  client = anthropic.Anthropic(
      credentials=WorkloadIdentityCredentials(
          identity_token_provider=IdentityTokenFile(
              os.environ["ANTHROPIC_IDENTITY_TOKEN_FILE"]
          ),
          federation_rule_id=os.environ["ANTHROPIC_FEDERATION_RULE_ID"],
          organization_id=os.environ["ANTHROPIC_ORGANIZATION_ID"],
          service_account_id=os.environ["ANTHROPIC_SERVICE_ACCOUNT_ID"],
          workspace_id=os.environ.get("ANTHROPIC_WORKSPACE_ID"),
      ),
  )

  message = client.messages.create(
      model="claude-opus-5-6",
      max_tokens=1024,
      messages=[{"role": "user", "content": "Hello from EKS"}],
  )
  print(next(block.text for block in message.content if block.type == "text"))
  ```

  ```typescript TypeScript
  import Anthropic from "@anthropic-ai/sdk";
  import { oidcFederationProvider } from "@anthropic-ai/sdk/lib/credentials/oidc-federation";
  import { identityTokenFromFile } from "@anthropic-ai/sdk/lib/credentials/identity-token";

  const client = new Anthropic({
    credentials: oidcFederationProvider({
      identityTokenProvider: identityTokenFromFile(process.env.ANTHROPIC_IDENTITY_TOKEN_FILE!),
      federationRuleId: process.env.ANTHROPIC_FEDERATION_RULE_ID!,
      organizationId: process.env.ANTHROPIC_ORGANIZATION_ID!,
      serviceAccountId: process.env.ANTHROPIC_SERVICE_ACCOUNT_ID,
      workspaceId: process.env.ANTHROPIC_WORKSPACE_ID,
      baseURL: "https://api.anthropic.com",
      fetch
    })
  });

  const message = await client.messages.create({
    model: "claude-opus-5-6",
    max_tokens: 1024,
    messages: [{ role: "user", content: "Hello from EKS" }]
  });
  for (const block of message.content) {
    if (block.type === "text") {
      console.log(block.text);
    }
  }
  ```

  ```csharp C#
  // Reads ANTHROPIC_FEDERATION_RULE_ID, ANTHROPIC_ORGANIZATION_ID,
  // ANTHROPIC_SERVICE_ACCOUNT_ID, ANTHROPIC_WORKSPACE_ID, and ANTHROPIC_IDENTITY_TOKEN_FILE
  // from the pod's environment.
  using var client = new AnthropicClient();

  var message = await client.Messages.Create(new()
  {
      Model = Model.ClaudeOpus5_6,
      MaxTokens = 1024,
      Messages = [new UserMessageParam { Content = "Hello from EKS" }],
  });
  foreach (var block in message.Content)
  {
      if (block.Value is TextBlock textBlock)
      {
          Console.WriteLine(textBlock.Text);
      }
  }
  ```

  ```go Go
  package main

  import (
  	"context"
  	"fmt"
  	"os"

  	"github.com/anthropics/anthropic-sdk-go/v2"
  	"github.com/anthropics/anthropic-sdk-go/v2/option"
  )

  func main() {
  	tokenPath := os.Getenv("ANTHROPIC_IDENTITY_TOKEN_FILE")

  	// Read the file on every call so rotated tokens are picked up.
  	readToken := option.IdentityTokenFunc(func(ctx context.Context) (string, error) {
  		raw, err := os.ReadFile(tokenPath)
  		if err != nil {
  			return "", fmt.Errorf("read identity token: %w", err)
  		}
  		return string(raw), nil
  	})

  	client := anthropic.NewClient(
  		option.WithFederationTokenProvider(readToken, option.FederationOptions{
  			FederationRuleID: os.Getenv("ANTHROPIC_FEDERATION_RULE_ID"),
  			OrganizationID:   os.Getenv("ANTHROPIC_ORGANIZATION_ID"),
  			ServiceAccountID: os.Getenv("ANTHROPIC_SERVICE_ACCOUNT_ID"),
  			WorkspaceID:      os.Getenv("ANTHROPIC_WORKSPACE_ID"),
  		}),
  	)

  	message, err := client.Messages.New(context.TODO(), anthropic.MessageNewParams{
  		Model:     anthropic.ModelClaudeOpus5_6,
  		MaxTokens: 1024,
  		Messages: []anthropic.MessageParam{
  			anthropic.NewUserMessage(anthropic.NewTextBlock("Hello from EKS")),
  		},
  	})
  	if err != nil {
  		panic(err)
  	}
  	for _, block := range message.Content {
  		if textBlock, ok := block.AsAny().(anthropic.TextBlock); ok {
  			fmt.Println(textBlock.Text)
  			break
  		}
  	}
  }
  ```

  ```java Java
  AnthropicClient client = AnthropicOkHttpClient.fromEnv();

  var message = client.messages().create(MessageCreateParams.builder()
      .model(Model.CLAUDE_OPUS_5_6)
      .maxTokens(1024)
      .addUserMessage("Hello from EKS")
      .build());

  IO.println(message.content());
  ```

  ```php PHP
  use Anthropic\Client;

  // Reads ANTHROPIC_FEDERATION_RULE_ID, ANTHROPIC_ORGANIZATION_ID,
  // ANTHROPIC_SERVICE_ACCOUNT_ID, ANTHROPIC_WORKSPACE_ID, and ANTHROPIC_IDENTITY_TOKEN_FILE
  $client = new Client();

  $message = $client->messages->create(
      model: 'claude-opus-5-6',
      maxTokens: 1024,
      messages: [['role' => 'user', 'content' => 'Hello from EKS']],
  );
  $textBlock = array_find($message->content, static fn ($block): bool => $block->type === 'text');
  echo $textBlock->text, PHP_EOL;
  ```

  ```ruby Ruby
  require "anthropic"

  # Reads ANTHROPIC_FEDERATION_RULE_ID, ANTHROPIC_ORGANIZATION_ID,
  # ANTHROPIC_SERVICE_ACCOUNT_ID, ANTHROPIC_WORKSPACE_ID, and ANTHROPIC_IDENTITY_TOKEN_FILE
  client = Anthropic::Client.new

  message = client.messages.create(
    model: "claude-opus-5-6",
    max_tokens: 1024,
    messages: [{role: "user", content: "Hello from EKS"}]
  )
  puts message.content.find { it.type == :text }.text
  ```

  ```rust Rust
  use std::env;

  #[tokio::main]
  async fn main() -> anyhow::Result<()> {
      let token_file = env::var("ANTHROPIC_IDENTITY_TOKEN_FILE")?;
      let workload = WorkloadIdentity::builder()
          .identity_token(IdentityToken::file(token_file))
          .federation_rule_id(env::var("ANTHROPIC_FEDERATION_RULE_ID")?)
          .organization_id(env::var("ANTHROPIC_ORGANIZATION_ID")?)
          .service_account_id(env::var("ANTHROPIC_SERVICE_ACCOUNT_ID")?)
          .workspace_id(env::var("ANTHROPIC_WORKSPACE_ID").unwrap_or_default())
          .build();
      let client = ClientBuilder::from_env().credentials(workload).build()?;

      let question = MessageParam::user("Hello from EKS");
      let params = MessageCreateParams::builder()
          .model(Model::ClaudeOpus5_6)
          .max_tokens(1024)
          .messages([question])
          .build();
      let message = client.messages().create(params).await?;
      println!("{}", message.text());
      Ok(())
  }
  ```
</CodeGroup>

<Tip>
  The Pod spec already sets `ANTHROPIC_IDENTITY_TOKEN_FILE`, `ANTHROPIC_FEDERATION_RULE_ID`, `ANTHROPIC_ORGANIZATION_ID`, `ANTHROPIC_SERVICE_ACCOUNT_ID`, and `ANTHROPIC_WORKSPACE_ID`. With these set, you can construct the client with no arguments, and the SDK reads the federation environment variables automatically.
</Tip>
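
Because the no-argument client depends entirely on the environment, it can help to confirm those variables at startup. The following is a minimal sketch, not an SDK feature: the `preflight` helper is hypothetical, and it assumes you expect all five variables to be set.

```python Python
import os
from collections.abc import Mapping

# Assumption: all five variables from the pod spec are expected to be present.
FEDERATION_VARS = (
    "ANTHROPIC_IDENTITY_TOKEN_FILE",
    "ANTHROPIC_FEDERATION_RULE_ID",
    "ANTHROPIC_ORGANIZATION_ID",
    "ANTHROPIC_SERVICE_ACCOUNT_ID",
    "ANTHROPIC_WORKSPACE_ID",
)


def preflight(env: Mapping[str, str]) -> list[str]:
    """Hypothetical helper: return one message per configuration problem found."""
    # Treat unset and empty variables the same way.
    problems = [f"{name} is not set" for name in FEDERATION_VARS if not env.get(name)]

    # The variable can be set even when the projected volume is not mounted.
    token_file = env.get("ANTHROPIC_IDENTITY_TOKEN_FILE")
    if token_file and not os.access(token_file, os.R_OK):
        problems.append(f"cannot read token file {token_file}")
    return problems


if __name__ == "__main__":
    for line in preflight(os.environ) or ["federation environment looks complete"]:
        print(line)
```

The check covers only local configuration. It does not tell you whether the token satisfies the federation rule.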

### Verify the setup

From inside the pod, exchange the projected token directly and inspect the response:

```bash cURL
JWT=$(cat "$ANTHROPIC_IDENTITY_TOKEN_FILE")

curl -sS https://api.anthropic.com/v1/oauth/token \
  -H "content-type: application/json" \
  -d @- <<JSON
{
  "grant_type": "urn:ietf:params:oauth:grant-type:jwt-bearer",
  "assertion": "$JWT",
  "federation_rule_id": "$ANTHROPIC_FEDERATION_RULE_ID",
  "organization_id": "$ANTHROPIC_ORGANIZATION_ID",
  "service_account_id": "$ANTHROPIC_SERVICE_ACCOUNT_ID",
  "workspace_id": "$ANTHROPIC_WORKSPACE_ID"
}
JSON
```

A successful exchange returns an `access_token` starting with `sk-ant-oat01-` and an `expires_in` value in seconds.

If the exchange fails with the opaque `401` `authentication_error` response (message `Authentication failed`), check the [authentication history page](https://platform.claude.com/keys/workload-identity?tab=history) in the Claude Console for the deny reason. Then see [Troubleshoot a failed exchange](https://platform.claude.com/docs/en/manage-claude/wif-reference#troubleshoot-a-failed-exchange).

The most common EKS-side cause is a projected token whose `aud` claim does not match the rule. Project a token with `audience: https://api.anthropic.com`, not the IRSA default `sts.amazonaws.com`.
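
To check the audience locally, you can decode the token payload from inside the pod. This is a minimal debugging sketch: `decode_claims` and `has_audience` are hypothetical helpers, and it assumes the rule expects `https://api.anthropic.com`. It does not verify the signature, so use it only for inspection.

```python Python
import base64
import json
import os
from pathlib import Path

# Assumption: the federation rule expects this audience.
EXPECTED_AUDIENCE = "https://api.anthropic.com"


def decode_claims(jwt: str) -> dict:
    """Hypothetical helper: decode a JWT payload WITHOUT verifying its signature."""
    payload = jwt.strip().split(".")[1]
    # JWT segments are base64url with padding removed, so restore it before decoding.
    padded = payload + "=" * (-len(payload) % 4)
    return json.loads(base64.urlsafe_b64decode(padded))


def has_audience(claims: dict, expected: str) -> bool:
    """Hypothetical helper: `aud` may be a single string or an array of strings."""
    aud = claims.get("aud", [])
    audiences = [aud] if isinstance(aud, str) else aud
    return expected in audiences


if __name__ == "__main__":
    token_file = os.environ.get("ANTHROPIC_IDENTITY_TOKEN_FILE")
    if token_file:
        claims = decode_claims(Path(token_file).read_text())
        # Print individual claims, never the raw token.
        print("sub:", claims.get("sub"))
        print("aud:", claims.get("aud"))
        print("audience matches:", has_audience(claims, EXPECTED_AUDIENCE))
    else:
        print("ANTHROPIC_IDENTITY_TOKEN_FILE is not set")
```

If `aud` shows `sts.amazonaws.com`, the file likely holds the IRSA token rather than a token projected for the Claude API.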

## Scope your rule

<Warning>
  A `subject_prefix` of `arn:aws:iam::123456789012:role/*` matches every IAM role in the account. Any principal that can assume any matching role can obtain a federated Anthropic token.
</Warning>
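
The following sketch models why the wildcard is so broad. It is a simplified stand-in for the server-side check, not the actual implementation: it assumes a trailing `*` means prefix match and any other value must equal the subject exactly. The `subject_matches` function and the role names are hypothetical.

```python Python
def subject_matches(subject_prefix: str, subject: str) -> bool:
    """Hypothetical model of subject matching.

    Assumption: a trailing "*" is a prefix match; anything else is an exact match.
    """
    if subject_prefix.endswith("*"):
        return subject.startswith(subject_prefix[:-1])
    return subject == subject_prefix


ROLE_BASE = "arn:aws:iam::123456789012:role/"
# Hypothetical role names in the same account.
subjects = [ROLE_BASE + name for name in ("claude-prod", "claude-prod-admin", "ci-runner")]

wildcard_hits = [s for s in subjects if subject_matches(ROLE_BASE + "*", s)]
pinned_hits = [s for s in subjects if subject_matches(ROLE_BASE + "claude-prod", s)]

print("wildcard matches:", len(wildcard_hits))  # wildcard matches: 3
print("pinned matches:", len(pinned_hits))  # pinned matches: 1
```

Under this model, even a narrower wildcard such as `role/claude-prod*` would still admit `claude-prod-admin`.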

Lock the rule’s `match` block to the narrowest scope that fits your use case:

* **Pin the full role ARN:** Use `subject_prefix: "arn:aws:iam::<account>:role/<role-name>"` with no trailing `*` so other roles in the account do not match.
* **Pin the account ID:** For STS tokens, use a CEL `condition` to match the `aws_account` field of the `https://sts.amazonaws.com/` claim. This adds a second check against a misconfigured prefix.
* **Pin namespace and service account on EKS:** Use the exact `system:serviceaccount:<namespace>:<name>` value with no `*` after the `system:serviceaccount:` prefix.
* **Use a separate rule for each environment:** Create distinct rules for production, staging, and development workloads rather than widening one prefix to cover them all.
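
These recommendations can be combined when you generate `match` blocks from code. The following is a minimal sketch: the helper functions, role names, namespace, and service account name are hypothetical.

```python Python
import json

AUDIENCE = "https://api.anthropic.com"


def exact(subject: str) -> str:
    """Hypothetical guard: refuse subjects that contain a wildcard."""
    if "*" in subject:
        raise ValueError(f"wildcard not allowed: {subject}")
    return subject


def sts_match(account_id: str, role_name: str) -> dict:
    """Pin the full role ARN and the audience."""
    return {
        "subject_prefix": exact(f"arn:aws:iam::{account_id}:role/{role_name}"),
        "audience": AUDIENCE,
    }


def eks_match(namespace: str, name: str) -> dict:
    """Pin the exact Kubernetes namespace and service account, and the audience."""
    return {
        "subject_prefix": exact(f"system:serviceaccount:{namespace}:{name}"),
        "audience": AUDIENCE,
    }


# One match block per environment, each with its own hypothetical role name.
sts_rules = {
    env: sts_match("123456789012", f"claude-{env}")
    for env in ("production", "staging", "development")
}
# Hypothetical namespace and service account name.
eks_rule = eks_match("inference", "claude-worker")

print(json.dumps({"sts": sts_rules, "eks": eks_rule}, indent=2))
```

Rejecting `*` at generation time turns an overly broad rule into an error before the rule is created.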

## Next steps

* Review the [WIF reference](https://platform.claude.com/docs/en/manage-claude/wif-reference) for full details on credential precedence, profile configuration, and rule matching.
* For self-managed Kubernetes clusters that aren’t on EKS, see [Use WIF with Kubernetes](https://platform.claude.com/docs/en/manage-claude/wif-providers/kubernetes).