---
title: Use WIF with GitHub Actions
url: https://platform.claude.com/docs/en/manage-claude/wif-providers/github-actions
description: Authenticate GitHub Actions workflows to the Claude API with short-lived identity tokens.
---

Every GitHub Actions workflow run can request a signed OpenID Connect (OIDC) identity token from GitHub’s hosted issuer at `https://token.actions.githubusercontent.com`. With Workload Identity Federation (WIF), your workflow exchanges that token for a short-lived Anthropic access token, which your CI jobs then use to call the Claude API.

The token’s `sub` claim encodes the repository and trigger context. For a push to a branch it has the form `repo:<owner>/<repo>:ref:refs/heads/<branch>`. Pull-request runs use `repo:<owner>/<repo>:pull_request`, and environment-gated deployments use `repo:<owner>/<repo>:environment:<name>`. Your federation rule matches against this claim (and others, such as `repository_owner` and `ref`) to determine which workflow runs can authenticate.
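
To predict which `sub` a run presents before you write a rule, you can model these three formats in a few lines. This is a minimal sketch: `expected_sub` is a hypothetical helper, and it assumes GitHub’s default subject format (no customized template), where a job that references an environment gets the `environment` form regardless of its trigger.

```python
def expected_sub(repo: str, event: str, branch: str = "", environment: str = "") -> str:
    """Hypothetical helper: build the default `sub` for `repo` (`<owner>/<repo>`)."""
    # Assumption: default subject format, where an environment takes precedence.
    if environment:
        return f"repo:{repo}:environment:{environment}"
    if event == "pull_request":
        return f"repo:{repo}:pull_request"
    # Any other run is treated as a branch run.
    return f"repo:{repo}:ref:refs/heads/{branch}"


print(expected_sub("your-org/your-repo", "push", branch="main"))
# repo:your-org/your-repo:ref:refs/heads/main
print(expected_sub("your-org/your-repo", "push", branch="main", environment="production"))
# repo:your-org/your-repo:environment:production
```

Under that assumption, adding an environment to an existing job changes its `sub`, so a rule written for the branch form stops matching.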

## Prerequisites

* Familiarity with [WIF concepts](https://platform.claude.com/docs/en/manage-claude/workload-identity-federation#concepts): service accounts, federation issuers, and federation rules.
* A GitHub repository where you can edit workflow files and grant the `id-token: write` permission.
* Permission to create service accounts, federation issuers, and federation rules in the Claude Console for your Anthropic organization.
* Your Anthropic organization ID. You can find it on the [Organization](https://platform.claude.com/settings/organization) page (`platform.claude.com/settings/organization`) in the Claude Console.

## Configure your workflow

GitHub only issues an identity token to jobs that explicitly request it. Add the `id-token: write` permission at the workflow or job level:

```yaml
permissions:
  id-token: write
  contents: read
```

Inside the job, the runner exposes two environment variables: `ACTIONS_ID_TOKEN_REQUEST_URL` and `ACTIONS_ID_TOKEN_REQUEST_TOKEN`. Call the request URL with the request token as a bearer credential and your chosen audience as a query parameter. Then write the returned JSON Web Token (JWT) to a file:

```yaml
- name: Fetch GitHub OIDC token
  run: |
    curl -sS -H "Authorization: Bearer $ACTIONS_ID_TOKEN_REQUEST_TOKEN" \
      "$ACTIONS_ID_TOKEN_REQUEST_URL&audience=https://api.anthropic.com" \
      | jq -r .value > /tmp/gha-jwt
```

If you prefer JavaScript, `actions/github-script` exposes the same capability through `core.getIDToken(audience)`:

```yaml
- name: Fetch GitHub OIDC token
  uses: actions/github-script@v8
  with:
    script: |
      const fs = require('fs');
      const token = await core.getIDToken('https://api.anthropic.com');
      fs.writeFileSync('/tmp/gha-jwt', token);
```
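
If your job already runs Python, the same request needs only the standard library. This sketch mirrors the `curl` step; the function names and the 10-second timeout are illustrative assumptions.

```python
import json
import os
import urllib.parse
import urllib.request


def build_token_request(url: str, token: str, audience: str) -> urllib.request.Request:
    """Hypothetical helper: build the GET request for GitHub's token endpoint."""
    # The request URL already has a query string, so append the audience with "&".
    full_url = f"{url}&audience={urllib.parse.quote(audience, safe='')}"
    return urllib.request.Request(full_url, headers={"Authorization": f"Bearer {token}"})


def fetch_github_jwt(audience: str) -> str:
    """Hypothetical helper: return the JWT from the response's `value` field."""
    request = build_token_request(
        os.environ["ACTIONS_ID_TOKEN_REQUEST_URL"],
        os.environ["ACTIONS_ID_TOKEN_REQUEST_TOKEN"],
        audience,
    )
    # Assumption: 10 seconds is enough for this request.
    with urllib.request.urlopen(request, timeout=10) as response:
        return json.load(response)["value"]


# The variable exists only in a job that has the id-token: write permission.
if "ACTIONS_ID_TOKEN_REQUEST_URL" in os.environ:
    jwt = fetch_github_jwt("https://api.anthropic.com")
    with open("/tmp/gha-jwt", "w") as token_file:
        token_file.write(jwt)
```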

The decoded token carries claims that describe the workflow run, and your federation rule matches against them. This abbreviated example shows a push to `main`:

```json
{
  "iss": "https://token.actions.githubusercontent.com",
  "sub": "repo:your-org/your-repo:ref:refs/heads/main",
  "aud": "https://api.anthropic.com",
  "repository": "your-org/your-repo",
  "repository_owner": "your-org",
  "ref": "refs/heads/main",
  "sha": "abc123...",
  "workflow": "CI",
  "actor": "octocat",
  "event_name": "push"
}
```

See [GitHub’s OIDC subject claim reference](https://docs.github.com/en/actions/deployment/security-hardening-your-deployments/about-security-hardening-with-openid-connect#example-subject-claims) for the full list of `sub` formats.
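
To see the claims your own run produces, you can decode the JWT payload locally. This is a debugging sketch: `decode_claims` is a hypothetical helper, it assumes the token is in `/tmp/gha-jwt`, and it does not verify the signature.

```python
import base64
import json
from pathlib import Path


def decode_claims(jwt: str) -> dict:
    """Hypothetical helper: decode a JWT payload WITHOUT verifying its signature."""
    # A JWT is header.payload.signature; the claims are in the middle segment.
    payload = jwt.strip().split(".")[1]
    # JWT segments omit base64 padding, so restore it before decoding.
    payload += "=" * (-len(payload) % 4)
    return json.loads(base64.urlsafe_b64decode(payload))


token_path = Path("/tmp/gha-jwt")  # Assumption: the fetch step wrote the token here.
if token_path.exists():
    claims = decode_claims(token_path.read_text())
    # Print selected claims only, so the token itself stays out of the job log.
    for name in ("sub", "aud", "ref", "repository_owner"):
        print(f"{name}: {claims.get(name)}")
```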

## Configure Anthropic

In the Claude Console, go to the [Workload identity](https://platform.claude.com/keys/workload-identity) page (`platform.claude.com/keys/workload-identity`), click **Connect workload**, and select the **GitHub Actions** tile. The wizard walks you through registering the issuer, creating a service account, and creating a federation rule.

Use the following values whether you enter them in the wizard or send them to the [Admin API](https://platform.claude.com/docs/en/manage-claude/wif-admin-api):

**Federation issuer:** GitHub publishes its OIDC discovery document and JSON Web Key Set (JWKS) publicly, so use discovery mode. Anthropic refreshes the keys automatically when GitHub rotates them.

```json
{
  "name": "github-actions",
  "issuer_url": "https://token.actions.githubusercontent.com",
  "jwks": { "type": "discovery" }
}
```
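
Discovery mode needs only the issuer URL because OIDC defines where the rest of the metadata lives. The following sketch shows the standard OIDC discovery lookup, not Anthropic’s implementation; the function names and timeout are illustrative assumptions.

```python
import json
import urllib.request


def discovery_url(issuer: str) -> str:
    """Hypothetical helper: return the standard OIDC discovery location."""
    return issuer.rstrip("/") + "/.well-known/openid-configuration"


def jwks_uri_from(document: dict, issuer: str) -> str:
    """Hypothetical helper: return the key set URL from a discovery document."""
    # OIDC discovery requires the document's issuer to equal the configured issuer.
    if document.get("issuer") != issuer:
        raise ValueError("discovery document issuer does not match issuer_url")
    return document["jwks_uri"]


def fetch_jwks_uri(issuer: str) -> str:
    """Hypothetical helper: download the discovery document and read `jwks_uri`."""
    # Assumption: 10 seconds is enough for this request.
    with urllib.request.urlopen(discovery_url(issuer), timeout=10) as response:
        return jwks_uri_from(json.load(response), issuer)


print(discovery_url("https://token.actions.githubusercontent.com"))
# https://token.actions.githubusercontent.com/.well-known/openid-configuration
```

Call `fetch_jwks_uri` with your `issuer_url` value to confirm that it resolves to a key set.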

**Federation rule:** Match only the workflow runs you intend to trust. See [Restrict which workflows can authenticate](https://platform.claude.com/docs/en/manage-claude/wif-providers/github-actions#restrict-which-workflows-can-authenticate) for how to scope these claims safely.

```json
{
  "name": "gha-main",
  "issuer_id": "fdis_...",
  "match": {
    "subject_prefix": "repo:your-org/your-repo:ref:refs/heads/main",
    "audience": "https://api.anthropic.com",
    "claims": {
      "repository_owner": "your-org"
    }
  },
  "target": {
    "type": "service_account",
    "service_account_id": "svac_..."
  },
  "workspace_id": "wrkspc_...",
  "oauth_scope": "workspace:developer",
  "token_lifetime_seconds": 600
}
```

Be as specific as the workload allows. The trailing segment of `sub` varies among `ref:...`, `environment:...`, and `pull_request`, so a rule pinned to one form does not match the others. Loosen `subject_prefix` to `repo:your-org/your-repo:*` (paired with a `claims.ref` constraint) only if the rule must match multiple event types from the same repository.
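
The following sketch shows why the `claims.ref` constraint matters once `subject_prefix` is loosened. It approximates rule evaluation and is not Anthropic’s matcher: `rule_matches` is a hypothetical helper that assumes a trailing `*` means a prefix match, any other value means an exact match, and every condition must pass.

```python
def rule_matches(match: dict, token: dict) -> bool:
    """Hypothetical approximation of evaluating a rule's `match` block."""
    pattern, sub = match["subject_prefix"], token.get("sub", "")
    # Assumption: a trailing "*" is a prefix match; anything else is exact.
    sub_ok = sub.startswith(pattern[:-1]) if pattern.endswith("*") else sub == pattern
    aud_ok = token.get("aud") == match["audience"]
    # Assumption: every entry under `claims` must equal the token's claim.
    claims_ok = all(token.get(k) == v for k, v in match.get("claims", {}).items())
    return sub_ok and aud_ok and claims_ok


AUD = "https://api.anthropic.com"
match = {
    "subject_prefix": "repo:your-org/your-repo:*",
    "audience": AUD,
    "claims": {"ref": "refs/heads/main"},
}

# Hypothetical claims for three runs from the same repository.
push = {"sub": "repo:your-org/your-repo:ref:refs/heads/main", "aud": AUD, "ref": "refs/heads/main"}
deploy = {"sub": "repo:your-org/your-repo:environment:production", "aud": AUD, "ref": "refs/heads/main"}
pull = {"sub": "repo:your-org/your-repo:pull_request", "aud": AUD, "ref": "refs/pull/1/merge"}

print([rule_matches(match, token) for token in (push, deploy, pull)])
# [True, True, False]
```

All three runs pass the loosened prefix; only the `ref` condition excludes the pull-request run.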

## Acquire and use a token

Set the federation environment variables on the job, and write GitHub’s OIDC token to the file that `ANTHROPIC_IDENTITY_TOKEN_FILE` names:

```yaml
name: Call Claude
on: push

permissions:
  id-token: write
  contents: read

jobs:
  call-claude:
    runs-on: ubuntu-latest
    env:
      ANTHROPIC_FEDERATION_RULE_ID: fdrl_...
      ANTHROPIC_ORGANIZATION_ID: 00000000-0000-0000-0000-000000000000
      ANTHROPIC_SERVICE_ACCOUNT_ID: svac_...
      ANTHROPIC_WORKSPACE_ID: wrkspc_...  # required when the rule covers multiple workspaces
      ANTHROPIC_IDENTITY_TOKEN_FILE: /tmp/gha-jwt
    steps:
      - uses: actions/checkout@v5
      - name: Fetch GitHub OIDC token
        run: |
          curl -sS -H "Authorization: Bearer $ACTIONS_ID_TOKEN_REQUEST_TOKEN" \
            "$ACTIONS_ID_TOKEN_REQUEST_URL&audience=https://api.anthropic.com" \
            | jq -r .value > "$ANTHROPIC_IDENTITY_TOKEN_FILE"
      - name: Run your script
        run: |
          pip install anthropic
          python your_script.py
```
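
A missing variable or a malformed token file is easier to diagnose before the exchange than after it. This optional sketch checks the job environment; `preflight_problems` is a hypothetical helper, and it assumes your rule covers a single workspace, so it does not require `ANTHROPIC_WORKSPACE_ID`.

```python
from collections.abc import Mapping
from pathlib import Path

# Assumption: single-workspace rule. Add ANTHROPIC_WORKSPACE_ID otherwise.
REQUIRED = (
    "ANTHROPIC_FEDERATION_RULE_ID",
    "ANTHROPIC_ORGANIZATION_ID",
    "ANTHROPIC_SERVICE_ACCOUNT_ID",
    "ANTHROPIC_IDENTITY_TOKEN_FILE",
)


def preflight_problems(env: Mapping) -> list:
    """Hypothetical helper: list setup problems; an empty list means none found."""
    problems = [f"{name} is not set" for name in REQUIRED if not env.get(name)]
    token_file = env.get("ANTHROPIC_IDENTITY_TOKEN_FILE")
    if token_file:
        path = Path(token_file)
        if not path.is_file():
            problems.append(f"{path} does not exist")
        # A signed JWT has three dot-separated segments; "null" or "" has none.
        elif path.read_text().strip().count(".") != 2:
            problems.append(f"{path} does not contain a JWT")
    return problems
```

Call `preflight_problems(os.environ)` at the top of `your_script.py` and exit if it returns anything.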

Then call the Claude API from your script. An SDK client that you create without credentials reads `ANTHROPIC_IDENTITY_TOKEN_FILE`, exchanges the JWT on the first request, and refreshes the access token automatically before it expires.

<CodeGroup>
  ```bash cURL
  JWT=$(cat /tmp/gha-jwt)

  ACCESS_TOKEN=$(curl -sS https://api.anthropic.com/v1/oauth/token \
    -H "content-type: application/json" \
    -d @- <<JSON | jq -r .access_token
  {
    "grant_type": "urn:ietf:params:oauth:grant-type:jwt-bearer",
    "assertion": "$JWT",
    "federation_rule_id": "$ANTHROPIC_FEDERATION_RULE_ID",
    "organization_id": "$ANTHROPIC_ORGANIZATION_ID",
    "service_account_id": "$ANTHROPIC_SERVICE_ACCOUNT_ID",
    "workspace_id": "$ANTHROPIC_WORKSPACE_ID"
  }
  JSON
  )

  curl https://api.anthropic.com/v1/messages \
    -H "authorization: Bearer $ACCESS_TOKEN" \
    -H "anthropic-version: 2026-10-21" \
    -H "content-type: application/json" \
    -d '{
      "model": "claude-opus-5-6",
      "max_tokens": 1024,
      "messages": [{"role": "user", "content": "Hello, Claude"}]
    }'
  ```

  ```bash CLI
  # Reads ANTHROPIC_FEDERATION_RULE_ID, ANTHROPIC_ORGANIZATION_ID,
  # ANTHROPIC_SERVICE_ACCOUNT_ID, and ANTHROPIC_IDENTITY_TOKEN_FILE
  # from the job environment.
  # For a rule enabled for all workspaces or more than one, set ANTHROPIC_PROFILE
  # to a federation profile that sets workspace_id.
  ant messages create \
    --model claude-opus-5-6 \
    --max-tokens 1024 \
    --message '{role: user, content: "Hello, Claude"}'
  ```

  ```python Python
  import anthropic

  # Reads ANTHROPIC_FEDERATION_RULE_ID, ANTHROPIC_ORGANIZATION_ID,
  # ANTHROPIC_SERVICE_ACCOUNT_ID, ANTHROPIC_WORKSPACE_ID, and ANTHROPIC_IDENTITY_TOKEN_FILE
  # from the job environment.
  client = anthropic.Anthropic()

  message = client.messages.create(
      model="claude-opus-5-6",
      max_tokens=1024,
      messages=[{"role": "user", "content": "Hello, Claude"}],
  )
  print(next(block.text for block in message.content if block.type == "text"))
  ```

  ```typescript TypeScript
  import Anthropic from "@anthropic-ai/sdk";

  // Reads ANTHROPIC_FEDERATION_RULE_ID, ANTHROPIC_ORGANIZATION_ID,
  // ANTHROPIC_SERVICE_ACCOUNT_ID, ANTHROPIC_WORKSPACE_ID, and ANTHROPIC_IDENTITY_TOKEN_FILE
  // from the job environment.
  const client = new Anthropic();

  const message = await client.messages.create({
    model: "claude-opus-5-6",
    max_tokens: 1024,
    messages: [{ role: "user", content: "Hello, Claude" }]
  });
  for (const block of message.content) {
    if (block.type === "text") {
      console.log(block.text);
    }
  }
  ```

  ```csharp C#
  using System;
  using Anthropic;
  using Anthropic.Models.Messages;

  // Reads ANTHROPIC_FEDERATION_RULE_ID, ANTHROPIC_ORGANIZATION_ID,
  // ANTHROPIC_SERVICE_ACCOUNT_ID, ANTHROPIC_WORKSPACE_ID, and ANTHROPIC_IDENTITY_TOKEN_FILE
  // from the job environment.
  using var client = new AnthropicClient();

  var message = await client.Messages.Create(new()
  {
      Model = Model.ClaudeOpus5_6,
      MaxTokens = 1024,
      Messages = [new UserMessageParam { Content = "Hello, Claude" }],
  });
  foreach (var block in message.Content)
  {
      if (block.Value is TextBlock textBlock)
      {
          Console.WriteLine(textBlock.Text);
      }
  }
  ```

  ```go Go
  package main

  import (
  	"context"
  	"fmt"

  	"github.com/anthropics/anthropic-sdk-go/v2"
  )

  func main() {
  	// Reads ANTHROPIC_FEDERATION_RULE_ID, ANTHROPIC_ORGANIZATION_ID,
  	// ANTHROPIC_SERVICE_ACCOUNT_ID, ANTHROPIC_WORKSPACE_ID, and ANTHROPIC_IDENTITY_TOKEN_FILE
  	// from the job environment.
  	client := anthropic.NewClient()

  	message, err := client.Messages.New(context.TODO(), anthropic.MessageNewParams{
  		Model:     anthropic.ModelClaudeOpus5_6,
  		MaxTokens: 1024,
  		Messages: []anthropic.MessageParam{
  			anthropic.NewUserMessage(anthropic.NewTextBlock("Hello, Claude")),
  		},
  	})
  	if err != nil {
  		panic(err)
  	}
  	for _, block := range message.Content {
  		if textBlock, ok := block.AsAny().(anthropic.TextBlock); ok {
  			fmt.Println(textBlock.Text)
  			break
  		}
  	}
  }
  ```

  ```java Java
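  import com.anthropic.client.AnthropicClient;
  import com.anthropic.client.okhttp.AnthropicOkHttpClient;
  import com.anthropic.models.messages.MessageCreateParams;
  import com.anthropic.models.messages.Model;

  void main() {
      // Reads the federation variables from the job environment.
      AnthropicClient client = AnthropicOkHttpClient.fromEnv();

      var message = client.messages().create(MessageCreateParams.builder()
          .model(Model.CLAUDE_OPUS_5_6)
          .maxTokens(1024)
          .addUserMessage("Hello, Claude")
          .build());

      IO.println(message.content());
  }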
  ```

  ```php PHP
  <?php

  require __DIR__ . '/vendor/autoload.php';

  use Anthropic\Client;

  // Reads ANTHROPIC_FEDERATION_RULE_ID, ANTHROPIC_ORGANIZATION_ID,
  // ANTHROPIC_SERVICE_ACCOUNT_ID, ANTHROPIC_WORKSPACE_ID, and ANTHROPIC_IDENTITY_TOKEN_FILE
  // from the job environment.
  $client = new Client();

  $message = $client->messages->create(
      model: 'claude-opus-5-6',
      maxTokens: 1024,
      messages: [['role' => 'user', 'content' => 'Hello, Claude']],
  );
  $textBlock = array_find($message->content, static fn ($block): bool => $block->type === 'text');
  echo $textBlock->text, PHP_EOL;
  ```

  ```ruby Ruby
  require "anthropic"

  # Reads ANTHROPIC_FEDERATION_RULE_ID, ANTHROPIC_ORGANIZATION_ID,
  # ANTHROPIC_SERVICE_ACCOUNT_ID, ANTHROPIC_WORKSPACE_ID, and ANTHROPIC_IDENTITY_TOKEN_FILE
  # from the job environment.
  client = Anthropic::Client.new

  message = client.messages.create(
    model: "claude-opus-5-6",
    max_tokens: 1024,
    messages: [{role: "user", content: "Hello, Claude"}]
  )
  puts message.content.find { it.type == :text }.text
  ```

  ```rust Rust
  // Reads ANTHROPIC_FEDERATION_RULE_ID, ANTHROPIC_ORGANIZATION_ID,
  // ANTHROPIC_SERVICE_ACCOUNT_ID, ANTHROPIC_WORKSPACE_ID, and ANTHROPIC_IDENTITY_TOKEN_FILE
  // from the job environment.
  let client = anthropic::Client::from_env()?;

  let question = MessageParam::user("Hello, Claude");
  let params = MessageCreateParams::new(Model::ClaudeOpus5_6, [question], 1024);
  let message = client.messages().create(params).await?;
  println!("{}", message.text());
  ```
</CodeGroup>

Each GitHub-issued identity token expires roughly 5 minutes after issuance. The token-request endpoint (`ACTIONS_ID_TOKEN_REQUEST_URL`) stays valid for the entire job, so you can fetch a fresh token at any point.

The SDK exchanges the token on first use, caches the resulting Anthropic access token, and rereads `ANTHROPIC_IDENTITY_TOKEN_FILE` on each refresh. For jobs that run longer than the Anthropic token’s lifetime, rerun the fetch step periodically (or wrap it in a background loop) so the file holds an unexpired token when the SDK refreshes. Alternatively, in SDKs other than Java, pass a token provider that calls `ACTIONS_ID_TOKEN_REQUEST_URL` directly instead of using the file path.
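
One way to run the background loop inside a long Python script is a daemon thread. This is a minimal sketch: the function names, the 120-second interval (chosen to stay well under the roughly 5-minute expiry), and the 10-second timeout are assumptions.

```python
import json
import os
import sys
import tempfile
import threading
import urllib.request
from collections.abc import Callable


def fetch_github_jwt() -> str:
    """Hypothetical helper: request a fresh identity token from the runner."""
    url = os.environ["ACTIONS_ID_TOKEN_REQUEST_URL"] + "&audience=https://api.anthropic.com"
    bearer = os.environ["ACTIONS_ID_TOKEN_REQUEST_TOKEN"]
    request = urllib.request.Request(url, headers={"Authorization": f"Bearer {bearer}"})
    with urllib.request.urlopen(request, timeout=10) as response:  # assumed timeout
        return json.load(response)["value"]


def write_atomically(path: str, token: str) -> None:
    """Hypothetical helper: replace `path` so readers never see a partial token."""
    fd, tmp_path = tempfile.mkstemp(dir=os.path.dirname(path) or ".")
    with os.fdopen(fd, "w") as tmp_file:
        tmp_file.write(token)
    os.replace(tmp_path, path)


def keep_token_fresh(fetch: Callable, path: str, interval: float = 120.0) -> threading.Event:
    """Hypothetical helper: refresh `path` every `interval` seconds (assumed value)."""
    # Write once up front so the file exists before the first API request.
    write_atomically(path, fetch())
    stop = threading.Event()

    def loop() -> None:
        # wait() returns True once the event is set, which ends the loop.
        while not stop.wait(interval):
            try:
                write_atomically(path, fetch())
            except OSError as error:
                # Keep the previous token and retry on the next interval.
                print(f"token refresh failed: {error}", file=sys.stderr)

    threading.Thread(target=loop, daemon=True).start()
    return stop
```

Call `stop = keep_token_fresh(fetch_github_jwt, os.environ["ANTHROPIC_IDENTITY_TOKEN_FILE"])` before you create the client, and `stop.set()` when the work finishes. Writing to a temporary file and renaming it avoids the window in which a shell redirect leaves the file empty.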

## Verify the setup

A successful exchange returns an `access_token` starting with `sk-ant-oat01-` and an `expires_in` value in seconds. A denied exchange returns an opaque `401` `authentication_error` with the fixed message `Authentication failed`, regardless of which check failed.

In most cases, the attempt’s entry on the [authentication history page](https://platform.claude.com/keys/workload-identity?tab=history) in the Claude Console shows the deny reason. [Troubleshoot a failed exchange](https://platform.claude.com/docs/en/manage-claude/wif-reference#troubleshoot-a-failed-exchange) walks through the checks in order. On the GitHub Actions side, the most common cause is a `sub` claim that doesn’t match the rule’s `subject_prefix`, because its trailing segment varies among `ref:...`, `environment:...`, and `pull_request` events. The history entry then shows the reason `match_subject_prefix`.
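
To test the exchange on its own, you can send the same request as the cURL example and check the response. This is a sketch, assuming the job sets all of the federation environment variables; the function names and timeout are illustrative.

```python
import json
import os
import urllib.error
import urllib.request

TOKEN_URL = "https://api.anthropic.com/v1/oauth/token"


def build_exchange_body(jwt: str, env) -> dict:
    """Hypothetical helper: build the same request body as the cURL example."""
    return {
        "grant_type": "urn:ietf:params:oauth:grant-type:jwt-bearer",
        "assertion": jwt,
        "federation_rule_id": env["ANTHROPIC_FEDERATION_RULE_ID"],
        "organization_id": env["ANTHROPIC_ORGANIZATION_ID"],
        "service_account_id": env["ANTHROPIC_SERVICE_ACCOUNT_ID"],
        "workspace_id": env["ANTHROPIC_WORKSPACE_ID"],
    }


def check_exchange_response(body: dict) -> int:
    """Hypothetical helper: check the token prefix and return `expires_in`."""
    if not body.get("access_token", "").startswith("sk-ant-oat01-"):
        raise ValueError("response does not contain the expected access token")
    return int(body["expires_in"])


def verify_exchange(env) -> int:
    """Hypothetical helper: exchange the JWT and return the lifetime in seconds."""
    with open(env["ANTHROPIC_IDENTITY_TOKEN_FILE"]) as token_file:
        jwt = token_file.read().strip()
    request = urllib.request.Request(
        TOKEN_URL,
        data=json.dumps(build_exchange_body(jwt, env)).encode(),  # data makes this a POST
        headers={"content-type": "application/json"},
    )
    try:
        with urllib.request.urlopen(request, timeout=10) as response:  # assumed timeout
            return check_exchange_response(json.load(response))
    except urllib.error.HTTPError as error:
        if error.code == 401:
            # The response is opaque, so point to where the deny reason appears.
            raise SystemExit("Exchange denied: check the authentication history page") from error
        raise


# Assumption: this variable is set only inside the configured job.
if "ANTHROPIC_IDENTITY_TOKEN_FILE" in os.environ:
    print(f"Exchange succeeded; token expires in {verify_exchange(os.environ)} seconds")
```

The script prints only the lifetime, which keeps the access token out of the job log.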

## Restrict which workflows can authenticate

<Warning>
  A `subject_prefix` of `repo:your-org/*` alone matches every repository in your organization, and without a `ref` constraint it also matches `pull_request` runs triggered from forks. Anyone who can open a pull request against a matching repository could obtain a federated Anthropic token.
</Warning>

Lock the rule’s `match` block to the narrowest scope that fits your use case:

* **Pin to a single repository:** Use `subject_prefix: "repo:your-org/your-repo:*"` so other repositories in the organization do not match.
* **Pin to a protected branch:** Add `"ref": "refs/heads/main"` (or your release branch) under `claims` so pull-request runs and feature branches do not match.
* **Pin the owner explicitly:** Add `"repository_owner": "your-org"` under `claims` as a defense-in-depth check against `sub` parsing edge cases.
* **Pin to a deployment environment:** For deploy jobs, match `subject_prefix: "repo:your-org/your-repo:environment:production"` and gate that environment with required reviewers in GitHub.
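
If you keep rule definitions in version control, these guidelines can be sketched as a review check. `scope_warnings` is a hypothetical helper, not an Anthropic tool, and it assumes that a `subject_prefix` without a trailing `*` names one specific branch or environment.

```python
import re


def scope_warnings(match: dict) -> list:
    """Hypothetical helper: flag a `match` block broader than the guidelines suggest."""
    prefix = match.get("subject_prefix", "")
    claims = match.get("claims", {})
    warnings = []
    # The prefix should spell out "repo:<owner>/<repo>:" with no wildcard inside it.
    if not re.match(r"repo:[^/:*]+/[^/:*]+:", prefix):
        warnings.append("not pinned to a single repository")
    # Assumption: without a trailing "*", the prefix names one branch or environment.
    names_context = ":ref:" in prefix or ":environment:" in prefix
    if "ref" not in claims and not (names_context and not prefix.endswith("*")):
        warnings.append("not pinned to a branch or environment")
    if "repository_owner" not in claims:
        warnings.append("repository_owner is not pinned")
    return warnings


broad = {"subject_prefix": "repo:your-org/*"}
narrow = {
    "subject_prefix": "repo:your-org/your-repo:environment:production",
    "claims": {"repository_owner": "your-org"},
}
print(len(scope_warnings(broad)), len(scope_warnings(narrow)))
# 3 0
```

A check like this sees only the rule, so confirm branch protection and required reviewers separately in GitHub.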

## Next steps

* [Workload Identity Federation](https://platform.claude.com/docs/en/manage-claude/workload-identity-federation): full setup walkthrough, environment variables, and credential precedence.
* [Authentication](https://platform.claude.com/docs/en/manage-claude/authentication): how federation compares to API keys.