---
title: Use WIF with Google Cloud
url: https://platform.claude.com/docs/en/manage-claude/wif-providers/gcp
description: Federate Google Cloud workloads (Cloud Run, Cloud Functions, App Engine, GCE, GKE) to the Claude API using Google-signed identity tokens.
---

Any Google Cloud compute environment with access to the instance metadata server can request a Google-signed identity token for its attached service account. These environments include Cloud Run, Cloud Functions, App Engine, Compute Engine (GCE), and Google Kubernetes Engine (GKE) with Workload Identity. The token’s issuer is `https://accounts.google.com`, and Anthropic can validate it directly through standard OpenID Connect (OIDC) discovery, with no extra Google Cloud configuration required.

This guide shows how to register the Google issuer with Anthropic and bind a Google service account to an Anthropic service account. It then shows how to have your workload exchange its identity token for a short-lived Claude API access token.

If you use Claude Models on Google Cloud (Anthropic managed), you don’t need this setup. Authenticate with [Google Cloud credentials](https://platform.claude.com/docs/en/build-with-claude/claude-models-on-google-cloud/anthropic-managed#authentication) instead.

## Prerequisites

* Familiarity with [Workload Identity Federation (WIF) concepts](https://platform.claude.com/docs/en/manage-claude/workload-identity-federation#concepts): service accounts, federation issuers, and federation rules.
* A Google Cloud project with a workload running on Cloud Run, Cloud Functions, App Engine, Compute Engine, or GKE.
* A user-managed Google service account attached to that workload (not the Compute Engine default service account).
* Permission to create service accounts, federation issuers, and federation rules in the Claude Console for your Anthropic organization.

## Configure Google Cloud

Google issues identity tokens automatically to any workload with an attached service account. On standard compute, attaching the right service account is the only step. On GKE, you also enable Workload Identity and bind the Kubernetes service account to a Google service account.

<Tabs>
  <Tab title="Cloud Run, Cloud Functions, App Engine, GCE">
    Attach a dedicated service account to your service or instance. For example, on Cloud Run:

    ```bash
    gcloud run deploy my-service \
      --service-account inference-worker@my-project.iam.gserviceaccount.com
    ```

    Inside the workload, the metadata server returns a signed identity token on demand. Request it with the `audience` you intend to register on the Anthropic side, and include `format=full` so the response carries the `email` claim:

    ```text wrap
    GET http://metadata.google.internal/computeMetadata/v1/instance/service-accounts/default/identity?audience=https://api.anthropic.com&format=full
    Metadata-Flavor: Google
    ```

    Or, with the gcloud CLI:

    ```bash
    gcloud auth print-identity-token \
      --audiences="https://api.anthropic.com" \
      --include-email
    ```

    For the SDK equivalents, see [Acquire and use the token](https://platform.claude.com/docs/en/manage-claude/wif-providers/gcp#acquire-and-use-the-token).

    The decoded token payload looks like this:

    ```json
    {
      "iss": "https://accounts.google.com",
      "aud": "https://api.anthropic.com",
      "sub": "104892...",
      "azp": "104892...",
      "email": "inference-worker@my-project.iam.gserviceaccount.com",
      "email_verified": true,
      "exp": 1775527120
    }
    ```

    The `sub` claim is the Google service account’s opaque numeric unique ID. The `email` claim is the human-readable service account address. Match on both `sub` and `email` in your federation rule.
  </Tab>

  <Tab title="GKE with Workload Identity">
    Enable [GKE Workload Identity](https://cloud.google.com/kubernetes-engine/docs/how-to/workload-identity) on your cluster. Then grant your Kubernetes service account the `roles/iam.workloadIdentityUser` role on a Google service account, and bind the two with the `iam.gke.io/gcp-service-account` annotation:

    ```yaml
    apiVersion: v1
    kind: ServiceAccount
    metadata:
      name: inference-worker
      namespace: prod
      annotations:
        iam.gke.io/gcp-service-account: inference-worker@my-project.iam.gserviceaccount.com
    ```

    With this binding in place, the GKE metadata server returns a Google-signed token in the same form as on Cloud Run and GCE. The `https://accounts.google.com` issuer, the `email` claim, and the fetch URL are all the same. Configure Anthropic exactly as in the next section.

    A `format=full` token from GKE also includes the `google.compute_engine.project_id`, `google.compute_engine.zone`, and `google.compute_engine.instance_name` claims. To scope access to a specific cluster or node pool, reference these claims in a federation rule’s `condition` matcher, a Common Expression Language (CEL) expression such as `claims.google.compute_engine.project_id == "my-project"`.

    <Note>
      You do not have to bind Kubernetes service accounts to Google service accounts. GKE pods can instead use the cluster’s own OIDC issuer (`https://container.googleapis.com/v1/projects/PROJECT/locations/REGION/clusters/CLUSTER`) with a projected `serviceAccountToken` volume. That path uses a cluster-specific issuer rather than `accounts.google.com`. See [Use WIF with Kubernetes](https://platform.claude.com/docs/en/manage-claude/wif-providers/kubernetes) for that pattern.
    </Note>
  </Tab>
</Tabs>
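Because the fetch URL is the same on every surface above, one helper can request the token anywhere. The following is a minimal sketch using only the Python standard library. The URL, header, and query parameters come from this page; the function names and the 5-second timeout are illustrative assumptions.

```python
import urllib.parse
import urllib.request

METADATA_IDENTITY_URL = (
    "http://metadata.google.internal/computeMetadata/v1"
    "/instance/service-accounts/default/identity"
)


# Hypothetical helper name.
def build_identity_request(audience: str) -> urllib.request.Request:
    """Build the metadata server request for a Google-signed identity token."""
    # format=full asks for the email claim that the federation rule matches on.
    query = urllib.parse.urlencode({"audience": audience, "format": "full"})
    return urllib.request.Request(
        f"{METADATA_IDENTITY_URL}?{query}",
        headers={"Metadata-Flavor": "Google"},
    )


# Hypothetical helper name; the 5-second timeout is an assumption.
def fetch_identity_token(audience: str, timeout: float = 5.0) -> str:
    """Return the raw JWT. urlopen raises HTTPError on 4xx and 5xx responses."""
    request = build_identity_request(audience)
    with urllib.request.urlopen(request, timeout=timeout) as response:
        return response.read().decode("utf-8").strip()
```

Call `fetch_identity_token("https://api.anthropic.com")` from inside the workload. The `metadata.google.internal` hostname does not resolve outside Google Cloud.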

## Configure Anthropic

In the Claude Console, go to the [Workload identity](https://platform.claude.com/keys/workload-identity) page (`platform.claude.com/keys/workload-identity`), click **Connect workload**, and select the **Google Cloud** tile. The wizard walks you through registering the issuer, creating a service account, and creating a federation rule.

Use the following values whether you enter them in the wizard or send them to the [Admin API](https://platform.claude.com/docs/en/manage-claude/wif-admin-api):

**Federation issuer:** Google publishes its OIDC discovery document publicly, so use discovery mode. This single issuer covers every Google Cloud surface (Cloud Run, GCE, Cloud Functions, App Engine, and GKE with Workload Identity). Differentiate workloads with rules, not issuers.

```json
{
  "name": "gcp",
  "issuer_url": "https://accounts.google.com",
  "jwks": { "type": "discovery" }
}
```
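In standard OIDC discovery, a verifier derives a well-known URL from the issuer and reads the location of the signing keys from the `jwks_uri` field. The following sketch shows that standard lookup so you can inspect what Google publishes. It is not Anthropic’s implementation, and the function names are illustrative assumptions.

```python
import json
import urllib.request


# Hypothetical helper names throughout.
def discovery_url(issuer_url: str) -> str:
    """Append the well-known path defined by OIDC discovery to the issuer."""
    return issuer_url.rstrip("/") + "/.well-known/openid-configuration"


def jwks_uri_from(document: dict, issuer_url: str) -> str:
    """Return the signing key location from a parsed discovery document."""
    # The document must name the same issuer that was used to fetch it.
    if document.get("issuer") != issuer_url:
        raise ValueError(f"issuer mismatch: {document.get('issuer')!r}")
    return document["jwks_uri"]


def lookup_jwks_uri(issuer_url: str) -> str:
    """Fetch the discovery document over HTTPS and extract jwks_uri."""
    with urllib.request.urlopen(discovery_url(issuer_url), timeout=5) as response:
        return jwks_uri_from(json.load(response), issuer_url)
```

Calling `lookup_jwks_uri("https://accounts.google.com")` requires outbound network access but no credentials, because the document is public.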

**Federation rule:** Match on both the `sub` and `email` claims. `email` is the readable service account address. `sub` is the service account’s numeric unique ID, which Google never reuses. Pinning `sub` protects the rule if someone deletes the service account and later creates a new one with the same email, because the new account gets a different ID. Find the unique ID with `gcloud iam service-accounts describe inference-worker@my-project.iam.gserviceaccount.com --format='value(uniqueId)'`.

```json
{
  "name": "gcp-inference-worker",
  "issuer_id": "fdis_...",
  "match": {
    "audience": "https://api.anthropic.com",
    "claims": {
      "sub": "104892101234567890123",
      "email": "inference-worker@my-project.iam.gserviceaccount.com"
    }
  },
  "target": {
    "type": "service_account",
    "service_account_id": "svac_..."
  },
  "workspace_id": "wrkspc_...",
  "oauth_scope": "workspace:developer",
  "token_lifetime_seconds": 600
}
```
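To see why pinning `sub` matters, the following sketch approximates the `match` block above as exact string comparisons. That matching logic is an assumption for illustration, not Anthropic’s rule evaluator, and the `sub` value for the recreated account is hypothetical.

```python
MATCH = {
    "audience": "https://api.anthropic.com",
    "claims": {
        "sub": "104892101234567890123",
        "email": "inference-worker@my-project.iam.gserviceaccount.com",
    },
}


# Hypothetical helper; assumes every matcher is an exact string comparison.
def matches_rule(match: dict, claims: dict) -> bool:
    """Return True only if the audience and every listed claim match."""
    if claims.get("aud") != match["audience"]:
        return False
    return all(claims.get(name) == value for name, value in match["claims"].items())


original = {
    "aud": "https://api.anthropic.com",
    "sub": "104892101234567890123",
    "email": "inference-worker@my-project.iam.gserviceaccount.com",
}
# Same email, but a hypothetical new ID after the account is deleted and recreated.
recreated = {**original, "sub": "118000000000000000001"}

print(matches_rule(MATCH, original))   # True
print(matches_rule(MATCH, recreated))  # False
```

A rule that matched on `email` alone would accept both tokens.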

## Acquire and use the token

Inside your Google Cloud workload, fetch the identity token from the metadata server. Then exchange it at `POST /v1/oauth/token` and call the Claude API with the returned access token. The SDK handles the exchange and refresh loop for you when you supply `identity_token_provider` (TypeScript: `identityTokenProvider`; PHP: `identityProvider`; C#: `IdentityTokenProvider`; Go: `option.WithFederationTokenProvider()`; Java: `IdentityTokenConfig`; Rust: `.identity_token()`), as shown in the following examples. Where that option takes a token provider, pass one that returns a fresh identity token from the metadata server.

<CodeGroup>
  ```bash cURL
  # Fetch the Google-signed identity token from the metadata server
  JWT=$(curl -sS -H "Metadata-Flavor: Google" \
    "http://metadata.google.internal/computeMetadata/v1/instance/service-accounts/default/identity?audience=https://api.anthropic.com&format=full")

  # Exchange it for an Anthropic access token
  RESPONSE=$(curl -sS https://api.anthropic.com/v1/oauth/token \
    -H "content-type: application/json" \
    -d @- <<JSON
  {
    "grant_type": "urn:ietf:params:oauth:grant-type:jwt-bearer",
    "assertion": "$JWT",
    "federation_rule_id": "$ANTHROPIC_FEDERATION_RULE_ID",
    "organization_id": "$ANTHROPIC_ORGANIZATION_ID",
    "service_account_id": "$ANTHROPIC_SERVICE_ACCOUNT_ID",
    "workspace_id": "$ANTHROPIC_WORKSPACE_ID"
  }
  JSON
  )
  ACCESS_TOKEN=$(jq -r .access_token <<<"$RESPONSE")

  # Call the Claude API
  curl -sS https://api.anthropic.com/v1/messages \
    -H "authorization: Bearer $ACCESS_TOKEN" \
    -H "anthropic-version: 2026-10-21" \
    -H "content-type: application/json" \
    -d '{
      "model": "claude-opus-5-6",
      "max_tokens": 1024,
      "messages": [{"role": "user", "content": "Hello from Cloud Run"}]
    }'
  ```

  ```bash CLI
  # Write the Google-signed identity token to a file the CLI can read
  export ANTHROPIC_IDENTITY_TOKEN_FILE=$(mktemp)
  curl -sS -H "Metadata-Flavor: Google" \
    "http://metadata.google.internal/computeMetadata/v1/instance/service-accounts/default/identity?audience=https://api.anthropic.com&format=full" \
    > "$ANTHROPIC_IDENTITY_TOKEN_FILE"

  # ANTHROPIC_FEDERATION_RULE_ID, ANTHROPIC_ORGANIZATION_ID, and
  # ANTHROPIC_SERVICE_ACCOUNT_ID are read from the environment.
  # For a rule enabled for all workspaces or more than one, set ANTHROPIC_PROFILE
  # to a federation profile that sets workspace_id.
  ant messages create \
    --model claude-opus-5-6 \
    --max-tokens 1024 \
    --message '{role: user, content: "Hello from Cloud Run"}'
  ```

  ```python Python
  import os
  import anthropic
  import google.auth.transport.requests
  import google.oauth2.id_token
  from anthropic import WorkloadIdentityCredentials

  AUDIENCE = "https://api.anthropic.com"


  def fetch_google_identity_token() -> str:
      request = google.auth.transport.requests.Request()
      return google.oauth2.id_token.fetch_id_token(request, AUDIENCE)


  client = anthropic.Anthropic(
      credentials=WorkloadIdentityCredentials(
          identity_token_provider=fetch_google_identity_token,
          federation_rule_id=os.environ["ANTHROPIC_FEDERATION_RULE_ID"],
          organization_id=os.environ["ANTHROPIC_ORGANIZATION_ID"],
          service_account_id=os.environ["ANTHROPIC_SERVICE_ACCOUNT_ID"],
          workspace_id=os.environ.get("ANTHROPIC_WORKSPACE_ID"),
      ),
  )

  message = client.messages.create(
      model="claude-opus-5-6",
      max_tokens=1024,
      messages=[{"role": "user", "content": "Hello from Cloud Run"}],
  )
  print(next(block.text for block in message.content if block.type == "text"))
  ```

  ```typescript TypeScript
  import Anthropic from "@anthropic-ai/sdk";
  import { oidcFederationProvider } from "@anthropic-ai/sdk/lib/credentials/oidc-federation";

  const METADATA_URL =
    "http://metadata.google.internal/computeMetadata/v1/instance/service-accounts/default/identity?audience=https://api.anthropic.com&format=full";

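  async function fetchGoogleIdentityToken(): Promise<string> {
    const response = await fetch(METADATA_URL, {
      headers: { "Metadata-Flavor": "Google" }
    });
    // fetch() does not reject on HTTP errors, so check the status explicitly
    if (!response.ok) {
      throw new Error(`Metadata server returned ${response.status}`);
    }
    return response.text();
  }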

  const client = new Anthropic({
    credentials: oidcFederationProvider({
      identityTokenProvider: fetchGoogleIdentityToken,
      federationRuleId: process.env.ANTHROPIC_FEDERATION_RULE_ID!,
      organizationId: process.env.ANTHROPIC_ORGANIZATION_ID!,
      serviceAccountId: process.env.ANTHROPIC_SERVICE_ACCOUNT_ID,
      workspaceId: process.env.ANTHROPIC_WORKSPACE_ID,
      baseURL: "https://api.anthropic.com",
      fetch
    })
  });

  const message = await client.messages.create({
    model: "claude-opus-5-6",
    max_tokens: 1024,
    messages: [{ role: "user", content: "Hello from Cloud Run" }]
  });
  for (const block of message.content) {
    if (block.type === "text") {
      console.log(block.text);
    }
  }
  ```

  ```csharp C#
  using Anthropic.Credentials;
  // ...

  var credentials = new WorkloadIdentityCredentials(new WorkloadIdentityOptions
  {
      FederationRuleId = Environment.GetEnvironmentVariable("ANTHROPIC_FEDERATION_RULE_ID")!,
      OrganizationId = Environment.GetEnvironmentVariable("ANTHROPIC_ORGANIZATION_ID"),
      ServiceAccountId = Environment.GetEnvironmentVariable("ANTHROPIC_SERVICE_ACCOUNT_ID"),
      WorkspaceId = Environment.GetEnvironmentVariable("ANTHROPIC_WORKSPACE_ID"),
      IdentityTokenProvider = new MetadataTokenProvider(),
  });
  using var client = new AnthropicClient(new ClientOptions { Credentials = credentials });

  var message = await client.Messages.Create(new()
  {
      Model = Model.ClaudeOpus5_6,
      MaxTokens = 1024,
      Messages = [new UserMessageParam { Content = "Hello from Cloud Run" }],
  });
  foreach (var block in message.Content)
  {
      if (block.Value is TextBlock textBlock)
      {
          Console.WriteLine(textBlock.Text);
      }
  }

  class MetadataTokenProvider : IIdentityTokenProvider
  {
      private const string METADATA_URL =
          "http://metadata.google.internal/computeMetadata/v1/instance/service-accounts/default/identity?audience=https://api.anthropic.com&format=full";

      private static readonly HttpClient httpClient = new()
      {
          DefaultRequestHeaders = { { "Metadata-Flavor", "Google" } },
      };

      public async Task<string> GetIdentityTokenAsync(CancellationToken ct = default)
      {
          return await httpClient.GetStringAsync(METADATA_URL, ct);
      }
  }
  ```

  ```go Go
  package main

  import (
  	"context"
  	"fmt"
  	"os"

  	"cloud.google.com/go/auth/credentials/idtoken"
  	"github.com/anthropics/anthropic-sdk-go/v2"
  	"github.com/anthropics/anthropic-sdk-go/v2/option"
  )

  const audience = "https://api.anthropic.com"

  func main() {
  	// Returns a Google-signed identity token for the configured audience.
  	googleIDToken := func(ctx context.Context) (string, error) {
  		creds, err := idtoken.NewCredentials(&idtoken.Options{Audience: audience})
  		if err != nil {
  			return "", err
  		}
  		tok, err := creds.Token(ctx)
  		if err != nil {
  			return "", err
  		}
  		return tok.Value, nil
  	}

  	client := anthropic.NewClient(
  		option.WithFederationTokenProvider(googleIDToken, option.FederationOptions{
  			FederationRuleID: os.Getenv("ANTHROPIC_FEDERATION_RULE_ID"),
  			OrganizationID:   os.Getenv("ANTHROPIC_ORGANIZATION_ID"),
  			ServiceAccountID: os.Getenv("ANTHROPIC_SERVICE_ACCOUNT_ID"),
  			WorkspaceID:      os.Getenv("ANTHROPIC_WORKSPACE_ID"),
  		}),
  	)

  	message, err := client.Messages.New(context.TODO(), anthropic.MessageNewParams{
  		Model:     anthropic.ModelClaudeOpus5_6,
  		MaxTokens: 1024,
  		Messages: []anthropic.MessageParam{
  			anthropic.NewUserMessage(anthropic.NewTextBlock("Hello from Cloud Run")),
  		},
  	})
  	if err != nil {
  		panic(err)
  	}
  	for _, block := range message.Content {
  		if textBlock, ok := block.AsAny().(anthropic.TextBlock); ok {
  			fmt.Println(textBlock.Text)
  			break
  		}
  	}
  }
  ```

  ```java Java
  import com.anthropic.config.AuthenticationConfig;
  import com.anthropic.config.AuthenticationType;
  import com.anthropic.config.IdentityTokenConfig;
  import com.anthropic.config.InMemoryProfileConfigProvider;
  import com.anthropic.config.ProfileConfig;
  // ...
  import java.net.URI;
  import java.net.http.HttpClient;
  import java.net.http.HttpRequest;
  import java.net.http.HttpResponse;

  void main() throws Exception {
      HttpClient http = HttpClient.newHttpClient();
      HttpRequest metadataRequest = HttpRequest.newBuilder()
          .uri(URI.create("http://metadata.google.internal/computeMetadata/v1/instance/service-accounts/default/identity?audience=https://api.anthropic.com&format=full"))
          .header("Metadata-Flavor", "Google")
          .build();

      // The Java SDK takes the token itself or a file path, not a function; with
      // source("value"), path(...) holds the token. The SDK sends that same token
      // at every refresh of the Anthropic access token, which fails once it has
      // expired or, if it has a jti claim, been used. For a longer-running
      // process, pass source("file") and write a new token to the file before
      // each refresh.
      String googleIdentityToken = http.send(metadataRequest, HttpResponse.BodyHandlers.ofString()).body();

      AnthropicClient client = AnthropicOkHttpClient.builder()
          .configurationProvider(InMemoryProfileConfigProvider.of(ProfileConfig.builder()
              .organizationId(System.getenv("ANTHROPIC_ORGANIZATION_ID"))
              .workspaceId(System.getenv("ANTHROPIC_WORKSPACE_ID"))
              .authentication(AuthenticationConfig.builder()
                  .type(AuthenticationType.OIDC_FEDERATION)
                  .federationRuleId(System.getenv("ANTHROPIC_FEDERATION_RULE_ID"))
                  .serviceAccountId(System.getenv("ANTHROPIC_SERVICE_ACCOUNT_ID"))
                  .identityToken(IdentityTokenConfig.builder()
                      .source("value")
                      .path(googleIdentityToken)
                      .build())
                  .build())
              .build()))
          .build();

      var message = client.messages().create(MessageCreateParams.builder()
          .model(Model.CLAUDE_OPUS_5_6)
          .maxTokens(1024)
          .addUserMessage("Hello from Cloud Run")
          .build());

      IO.println(message.content());
  }
  ```

  ```php PHP
  use Anthropic\Client;
  use Anthropic\Lib\Credentials\CredentialResult;
  use Anthropic\Lib\Credentials\IdentityTokenProvider;
  use Anthropic\Lib\Credentials\TokenCache;
  use Anthropic\Lib\Credentials\WorkloadIdentityCredentials;
  use Anthropic\Messages\Model;

  const METADATA_URL = 'http://metadata.google.internal/computeMetadata/v1/instance/service-accounts/default/identity?audience=https://api.anthropic.com&format=full';

  class GoogleIdentityToken implements IdentityTokenProvider
  {
      public function getIdentityToken(): string
      {
          $context = stream_context_create([
              'http' => ['header' => "Metadata-Flavor: Google\r\n"],
          ]);

          return file_get_contents(METADATA_URL, false, $context);
      }
  }

  $credentials = new CredentialResult(
      provider: new TokenCache(new WorkloadIdentityCredentials(
          identityProvider: new GoogleIdentityToken(),
          federationRuleId: getenv('ANTHROPIC_FEDERATION_RULE_ID'),
          organizationId: getenv('ANTHROPIC_ORGANIZATION_ID'),
          serviceAccountId: getenv('ANTHROPIC_SERVICE_ACCOUNT_ID'),
          workspaceId: getenv('ANTHROPIC_WORKSPACE_ID') ?: null,
      )),
  );
  $client = new Client(credentials: $credentials);

  $message = $client->messages->create(
      model: Model::CLAUDE_OPUS_5_6,
      maxTokens: 1024,
      messages: [['role' => 'user', 'content' => 'Hello from Cloud Run']],
  );
  $textBlock = array_find($message->content, static fn ($block): bool => $block instanceof \Anthropic\Messages\TextBlock);
  echo $textBlock->text, PHP_EOL;
  ```

  ```ruby Ruby
  require "anthropic"
  require "net/http"

  METADATA_URL = "http://metadata.google.internal/computeMetadata/v1/instance/service-accounts/default/identity?audience=https://api.anthropic.com&format=full"

  credentials = Anthropic::Credentials::WorkloadIdentity.new(
    identity_token_provider: -> { Net::HTTP.get(URI(METADATA_URL), {"Metadata-Flavor" => "Google"}) },
    federation_rule_id: ENV.fetch("ANTHROPIC_FEDERATION_RULE_ID"),
    organization_id: ENV.fetch("ANTHROPIC_ORGANIZATION_ID"),
    service_account_id: ENV.fetch("ANTHROPIC_SERVICE_ACCOUNT_ID"),
    workspace_id: ENV["ANTHROPIC_WORKSPACE_ID"]
  )
  client = Anthropic::Client.new(credentials: credentials)

  message = client.messages.create(
    model: Anthropic::Model::CLAUDE_OPUS_5_6,
    max_tokens: 1024,
    messages: [{role: "user", content: "Hello from Cloud Run"}]
  )
  puts message.content.find { |block| block.is_a?(Anthropic::Models::TextBlock) }.text
  ```

  ```rust Rust
  // cargo add google-cloud-auth --features idtoken
  // cargo add anyhow
  // cargo add tokio --features macros,rt-multi-thread
  use std::env;

  use anthropic::{
      ClientBuilder,
      credentials::{IdentityToken, WorkloadIdentity},
      types::messages::{MessageCreateParams, MessageParam, Model},
  };
  use google_cloud_auth::credentials::idtoken;

  const AUDIENCE: &str = "https://api.anthropic.com";

  async fn fetch_google_identity_token() -> anyhow::Result<String> {
      let credentials = idtoken::Builder::new(AUDIENCE)
          .with_include_email()
          .build()?;
      Ok(credentials.id_token().await?)
  }

  #[tokio::main]
  async fn main() -> anyhow::Result<()> {
      let workload = WorkloadIdentity::builder()
          .identity_token(IdentityToken::from_fn(fetch_google_identity_token))
          .federation_rule_id(env::var("ANTHROPIC_FEDERATION_RULE_ID")?)
          .organization_id(env::var("ANTHROPIC_ORGANIZATION_ID")?)
          .service_account_id(env::var("ANTHROPIC_SERVICE_ACCOUNT_ID")?)
          .workspace_id(env::var("ANTHROPIC_WORKSPACE_ID").unwrap_or_default())
          .build();
      let client = ClientBuilder::from_env().credentials(workload).build()?;

      let question = MessageParam::user("Hello from Cloud Run");
      let params = MessageCreateParams::builder()
          .model(Model::ClaudeOpus5_6)
          .max_tokens(1024)
          .messages([question])
          .build();
      let message = client.messages().create(params).await?;
      println!("{}", message.text());
      Ok(())
  }
  ```
</CodeGroup>

Google identity tokens expire after roughly 1 hour. When you supply a token provider, the SDK calls it again and repeats the exchange automatically before expiry. For shell scripts that run longer than the access token’s `expires_in`, fetch a new identity token on a timer and repeat the exchange.
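If you run the exchange yourself instead of through an SDK, the refresh logic can be sketched as a small cache. The request body mirrors the cURL example above. The class and function names, the 60-second safety margin, and the timeout are assumptions for illustration, not the SDK’s behavior.

```python
import json
import os
import time
import urllib.request
from typing import Callable, Optional


# Hypothetical helper; sends the same fields as the cURL example.
def exchange_identity_token(jwt: str) -> dict:
    body = {
        "grant_type": "urn:ietf:params:oauth:grant-type:jwt-bearer",
        "assertion": jwt,
        "federation_rule_id": os.environ["ANTHROPIC_FEDERATION_RULE_ID"],
        "organization_id": os.environ["ANTHROPIC_ORGANIZATION_ID"],
        "service_account_id": os.environ["ANTHROPIC_SERVICE_ACCOUNT_ID"],
        "workspace_id": os.environ["ANTHROPIC_WORKSPACE_ID"],
    }
    request = urllib.request.Request(
        "https://api.anthropic.com/v1/oauth/token",
        data=json.dumps(body).encode("utf-8"),  # supplying data makes this a POST
        headers={"content-type": "application/json"},
    )
    with urllib.request.urlopen(request, timeout=10) as response:
        return json.load(response)


# Hypothetical class; the 60-second margin is an assumption.
class AccessTokenCache:
    def __init__(
        self,
        fetch_identity_token: Callable[[], str],
        exchange: Callable[[str], dict] = exchange_identity_token,
        margin_seconds: float = 60,
        clock: Callable[[], float] = time.monotonic,
    ) -> None:
        self._fetch = fetch_identity_token
        self._exchange = exchange
        self._margin = margin_seconds
        self._clock = clock
        self._token: Optional[str] = None
        self._refresh_at = 0.0

    def get(self) -> str:
        """Return the cached access token, refreshing it near expiry."""
        now = self._clock()
        if self._token is None or now >= self._refresh_at:
            # Fetch the identity token again so an expired one is never reused.
            response = self._exchange(self._fetch())
            self._token = response["access_token"]
            self._refresh_at = now + response["expires_in"] - self._margin
        return self._token
```

With an `expires_in` of 600 seconds and a 60-second margin, the cache repeats the exchange on the first call made 540 seconds or more after the previous exchange started.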

## Verify the setup

From inside your workload, decode the identity token and confirm the claims match your rule:

```bash cURL
curl -sS -H "Metadata-Flavor: Google" \
  "http://metadata.google.internal/computeMetadata/v1/instance/service-accounts/default/identity?audience=https://api.anthropic.com&format=full" \
  | jq -rR 'split(".")[1] | gsub("-";"+") | gsub("_";"/") | @base64d | fromjson'
```

Check that `iss` is `https://accounts.google.com`, `aud` is `https://api.anthropic.com`, and `sub` and `email` match the values in your federation rule. Then run the exchange from the previous section. A successful exchange returns an `access_token` starting with `sk-ant-oat01-` and an `expires_in` value in seconds.

If the exchange fails with the opaque `401` `authentication_error` response (message `Authentication failed`), check the [authentication history page](https://platform.claude.com/keys/workload-identity?tab=history) in the Claude Console for the deny reason. Then see [Troubleshoot a failed exchange](https://platform.claude.com/docs/en/manage-claude/wif-reference#troubleshoot-a-failed-exchange). The most common cause on the Google Cloud side is a missing `email` claim. Request the token with `format=full` so that it includes the claim.
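To automate the claim check, the following sketch decodes the token payload and reports any claim that differs from what the rule expects. It does not verify the signature, so treat it as a debugging aid only. The helper names are illustrative assumptions, and the expected values are the examples used on this page.

```python
import base64
import json

EXPECTED_CLAIMS = {
    "iss": "https://accounts.google.com",
    "aud": "https://api.anthropic.com",
    "sub": "104892101234567890123",
    "email": "inference-worker@my-project.iam.gserviceaccount.com",
}


# Hypothetical helper; decodes only and does NOT verify the signature.
def decode_payload(token: str) -> dict:
    payload = token.split(".")[1]
    # JWT segments are base64url without padding, so restore it before decoding.
    padded = payload + "=" * (-len(payload) % 4)
    return json.loads(base64.urlsafe_b64decode(padded))


# Hypothetical helper.
def find_mismatches(claims: dict, expected: dict) -> dict:
    """Map each mismatched claim to its actual value (None if absent)."""
    return {
        name: claims.get(name)
        for name, value in expected.items()
        if claims.get(name) != value
    }
```

An empty result from `find_mismatches(decode_payload(token), EXPECTED_CLAIMS)` means all four claims match. A result that maps `email` to `None` points to a token requested without `format=full`.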

## Scope your rule

<Warning>
  The Google `sub` claim is the service account’s opaque numeric unique ID and has no stable prefix. A `subject_prefix` with a trailing `*` matches arbitrary service accounts across every Google Cloud project, and any of them could obtain a federated Anthropic token.
</Warning>
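The following sketch illustrates the risk. It assumes a trailing `*` behaves as a plain string prefix match, and the second ID is a hypothetical service account in someone else’s project.

```python
# Hypothetical helper; assumes a trailing * means "starts with".
def matches_subject(pattern: str, subject: str) -> bool:
    if pattern.endswith("*"):
        return subject.startswith(pattern[:-1])
    return subject == pattern


yours = "104892101234567890123"
stranger = "104811111111111111111"  # hypothetical ID from an unrelated project

print(matches_subject("1048*", yours))     # True
print(matches_subject("1048*", stranger))  # True: the prefix says nothing about ownership
print(matches_subject(yours, stranger))    # False: an exact match rejects it
```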

Lock the rule’s `match` block to the narrowest scope that fits your use case:

* **Match `sub` exactly:** Set the full numeric unique ID in `claims.sub` and never use `subject_prefix` for Google tokens.
* **Pin the `email` claim:** Add `claims.email` alongside `sub` so both the stable ID and the readable address must match.
* **Pin the audience:** Set `audience` to the exact value you request from the metadata server so the rule rejects tokens issued for other consumers.
* **Pin the project on GKE:** For `format=full` tokens, add a `condition` such as `claims.google.compute_engine.project_id == "my-project"` to restrict the rule to one project’s nodes.
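If you manage rules as JSON, these recommendations can be sketched as a pre-submit check. The function name and messages are illustrative, and the sketch assumes `subject_prefix` and `condition` sit at the top level of `match` alongside `audience` and `claims`.

```python
# Hypothetical linter; assumes subject_prefix and condition are top-level keys of match.
def audit_match(match: dict, gke: bool = False) -> list:
    """Return one message for each recommendation the match block misses."""
    claims = match.get("claims", {})
    problems = []
    if "subject_prefix" in match:
        problems.append("remove subject_prefix")
    # Google unique IDs are numeric, so this also rejects wildcards.
    if not str(claims.get("sub", "")).isdigit():
        problems.append("set claims.sub to the full numeric ID")
    if not claims.get("email"):
        problems.append("pin claims.email")
    if not match.get("audience"):
        problems.append("pin audience")
    # Only checks that the condition mentions the claim; it does not parse CEL.
    if gke and "google.compute_engine.project_id" not in match.get("condition", ""):
        problems.append("add a project_id condition")
    return problems


narrow = {
    "audience": "https://api.anthropic.com",
    "claims": {
        "sub": "104892101234567890123",
        "email": "inference-worker@my-project.iam.gserviceaccount.com",
    },
    "condition": 'claims.google.compute_engine.project_id == "my-project"',
}
print(audit_match(narrow, gke=True))  # []
```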

## Next steps

* Read the [Workload Identity Federation](https://platform.claude.com/docs/en/manage-claude/workload-identity-federation) page for the full resource model and SDK credential precedence.
* Add a separate federation rule for each environment (production, staging) so you can revoke one without affecting the others.
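One way to keep per-environment rules consistent is to generate them from the rule shape shown earlier on this page. This is a minimal sketch that assumes one Google project and service account per environment. The project names, unique IDs, and naming scheme are hypothetical, and the `...` IDs are placeholders for your own values.

```python
import json

# Hypothetical environments: name -> (Google Cloud project, service account unique ID).
ENVIRONMENTS = {
    "production": ("my-project-prod", "104892101234567890123"),
    "staging": ("my-project-staging", "117000000000000000002"),
}


# Hypothetical helper; fields mirror the federation rule example on this page.
def build_rule(environment: str, project: str, unique_id: str) -> dict:
    return {
        "name": f"gcp-inference-worker-{environment}",
        "issuer_id": "fdis_...",  # the same Google issuer serves every rule
        "match": {
            "audience": "https://api.anthropic.com",
            "claims": {
                "sub": unique_id,
                "email": f"inference-worker@{project}.iam.gserviceaccount.com",
            },
        },
        "target": {"type": "service_account", "service_account_id": "svac_..."},
        "workspace_id": "wrkspc_...",
        "oauth_scope": "workspace:developer",
        "token_lifetime_seconds": 600,
    }


rules = [build_rule(env, *values) for env, values in ENVIRONMENTS.items()]
print(json.dumps(rules, indent=2))
```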