---
title: Use WIF with Idira Secure Workload Access
url: https://platform.claude.com/docs/en/manage-claude/wif-providers/idira-swa
description: Federate Idira Secure Workload Access (SPIFFE) workload identities to the Claude API with Workload Identity Federation.
---

Secure Workload Access (SWA) is the [SPIFFE](https://spiffe.io/) implementation in Secrets Manager from Idira (formerly CyberArk). SWA gives your workload a SPIFFE ID and issues it a JWT-SVID (SPIFFE Verifiable Identity Document). A JWT-SVID is a short-lived JSON Web Token (JWT) that carries the ID.

To call the Claude API, your workload exchanges the JWT-SVID for an Anthropic access token through [Workload Identity Federation](https://platform.claude.com/docs/en/manage-claude/workload-identity-federation) (WIF). This works anywhere the SWA Agent runs: Kubernetes pods, virtual machines (VMs), and bare-metal hosts.

## Before you begin

You need:

* An SWA trust domain with a node group that assigns your workload a SPIFFE ID. To set up SWA, see [Authenticate Secure Workload Access workloads with the Claude API](https://docs.cyberark.com/secrets-manager-saas/latest/en/content/conjurcloud/ccl-swa-claude.htm) in Idira’s documentation.
* The SWA Agent running on your workload’s host.
* The trust domain’s `jwt.token_ttl` set to `3600` seconds or less. By default, Anthropic rejects JWT-SVIDs that last longer.
* Permission to create service accounts, federation issuers, and federation rules in the Claude Console.

## Connect your workload

In this setup, [spiffe-helper](https://github.com/spiffe/spiffe-helper) keeps a current JWT-SVID in a file, and the SDK reads that file. To fetch the JWT-SVID in your code, [use a token provider](https://platform.claude.com/docs/en/manage-claude/wif-providers/idira-swa#use-a-token-provider-instead-of-a-file) instead.

If your SPIFFE IDs use a custom template or include a pod or container name, see [Special cases](https://platform.claude.com/docs/en/manage-claude/wif-providers/idira-swa#special-cases) first.

<Steps>
  <Step title="Find the issuer URL">
    To find your trust domain’s issuer URL, request the trust domain from the Secrets Manager API. Replace `acme` with your tenant subdomain and `prod.example.com` with your trust domain name. Set `TOKEN` to a Secrets Manager access token, as described in [Configure OIDC issuer values for Secure Workload Access](https://docs.cyberark.com/secrets-manager-saas/latest/en/content/conjurcloud/ccl-swa-oidc.htm).

    ```bash
    curl -sS "https://acme.secretsmgr.cyberark.cloud/api/swa/trust-domains/prod.example.com" \
      -H "Authorization: Token token=\"$TOKEN\"" \
      -H "Accept: application/x.secretsmgr.v2+json"
    ```

    In the response, find `jwt.discovery_endpoints.oidc_discovery_url`. To get the issuer URL, remove `/.well-known/openid-configuration` from the end.
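
To script this step, you can parse the response instead of editing the URL by hand. This minimal sketch assumes the response is JSON with the nested field named above. The `issuer_url` helper is hypothetical, and the sample body is a trimmed stand-in for the real response.

```python
import json

SUFFIX = "/.well-known/openid-configuration"


def issuer_url(trust_domain: dict) -> str:
    """Hypothetical helper: derive the issuer URL from the trust domain response."""
    url = trust_domain["jwt"]["discovery_endpoints"]["oidc_discovery_url"]
    if not url.endswith(SUFFIX):
        raise ValueError(f"unexpected discovery URL: {url}")
    # Remove only the suffix, so the rest of the URL stays exactly as issued.
    return url[: -len(SUFFIX)]


# Assumption: a trimmed stand-in for the response body, with only the field we read.
sample_body = """
{"jwt": {"discovery_endpoints": {"oidc_discovery_url":
  "https://acme.secretsmgr.cyberark.cloud/api/swa/trust-domains/prod.example.com/.well-known/openid-configuration"}}}
"""

print(issuer_url(json.loads(sample_body)))
# https://acme.secretsmgr.cyberark.cloud/api/swa/trust-domains/prod.example.com
```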
  </Step>

  <Step title="Check that Anthropic can reach the issuer">
    To confirm that Anthropic can fetch your trust domain’s public keys, request the OpenID Connect (OIDC) discovery document. Send the request from outside your network, with no credentials. Use the `oidc_discovery_url` value from the previous step:

    ```bash
    curl -sS "https://acme.secretsmgr.cyberark.cloud/api/swa/trust-domains/prod.example.com/.well-known/openid-configuration"
    ```

    Check that `issuer` in the response matches your issuer URL exactly. Then, request the `jwks_uri` URL and check that `keys` isn’t empty. If either request fails, see [If Anthropic can’t reach your issuer](https://platform.claude.com/docs/en/manage-claude/wif-providers/idira-swa#if-anthropic-cant-reach-your-issuer).
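
Both checks can be sketched as one script. The `fetch_json` and `check_issuer` helpers and the `ISSUER_URL` variable are hypothetical names for this example. The script only approximates Anthropic’s view of your issuer, so run it from outside your network.

```python
import json
import os
from urllib.request import urlopen


def fetch_json(url: str) -> dict:
    """Hypothetical helper: GET a URL with no credentials and parse the JSON body."""
    with urlopen(url, timeout=10) as response:
        return json.load(response)


def check_issuer(issuer: str, fetch=fetch_json) -> list:
    """Hypothetical helper: return a list of problems, empty if both checks pass."""
    problems = []
    discovery = fetch(issuer.rstrip("/") + "/.well-known/openid-configuration")
    # Compare exactly: a trailing slash counts as a difference.
    if discovery.get("issuer") != issuer:
        problems.append(f"issuer mismatch: got {discovery.get('issuer')!r}")
    jwks = fetch(discovery["jwks_uri"])
    if not jwks.get("keys"):
        problems.append("the JWKS has no keys")
    return problems


# Assumption: you pass the issuer URL in a variable named ISSUER_URL.
if "ISSUER_URL" in os.environ:
    print(check_issuer(os.environ["ISSUER_URL"]) or "OK")
```

If either request fails, `urlopen` raises an exception instead of returning a problem list.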
  </Step>

  <Step title="Find the SPIFFE ID">
    To get the SPIFFE ID, fill in your node group’s template. The defaults are:

    * **Kubernetes:** `spiffe://<trust-domain>/<node-group>/ns/<namespace>/sa/<service-account>`
    * **Unix hosts:** `spiffe://<trust-domain>/<node-group>/workload/<identifier>`

    SWA identifies the process that requests the JWT-SVID, which in this setup is spiffe-helper. Fill in the values for where spiffe-helper runs. In Kubernetes, use your pod’s namespace and Kubernetes service account. After step 6, you can [check the claims](https://platform.claude.com/docs/en/manage-claude/wif-providers/idira-swa#check-the-claims) to confirm the ID.
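
As a worked example, this sketch fills in both default templates. It assumes your node group uses the defaults. The Kubernetes values are the placeholders used throughout this page, and `vm-nodegroup` and `my-workload` are hypothetical.

```python
# The default templates, rewritten as Python format strings.
K8S_TEMPLATE = "spiffe://{trust_domain}/{node_group}/ns/{namespace}/sa/{service_account}"
UNIX_TEMPLATE = "spiffe://{trust_domain}/{node_group}/workload/{identifier}"

k8s_id = K8S_TEMPLATE.format(
    trust_domain="prod.example.com",
    node_group="k8s-nodegroup",
    namespace="my-namespace",
    service_account="my-service-account",
)
print(k8s_id)
# spiffe://prod.example.com/k8s-nodegroup/ns/my-namespace/sa/my-service-account

# Assumption: the node group and identifier below are hypothetical values.
unix_id = UNIX_TEMPLATE.format(
    trust_domain="prod.example.com",
    node_group="vm-nodegroup",
    identifier="my-workload",
)
print(unix_id)
# spiffe://prod.example.com/vm-nodegroup/workload/my-workload
```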
  </Step>

  <Step title="Configure Claude Platform">
    In the Claude Console, go to the [Workload identity](https://platform.claude.com/keys/workload-identity) page (`platform.claude.com/keys/workload-identity`) and click **Connect workload** to open the wizard. Select **New provider**, then **Custom OIDC**. Your workload needs a federation issuer, a federation rule, and a service account.

    The wizard creates these resources for you. Use the following values whether you enter them in the wizard or send them to the [Admin API](https://platform.claude.com/docs/en/manage-claude/wif-admin-api):

    1. **Federation issuer:** Register the SWA issuer URL in `discovery` mode.

       ```json
       {
         "name": "swa-prod",
         "issuer_url": "https://acme.secretsmgr.cyberark.cloud/api/swa/trust-domains/prod.example.com",
         "jwks": { "type": "discovery" }
       }
       ```

    2. **Federation rule:** To give access only to your workload, set `subject_prefix` to the full SPIFFE ID and `audience` to `https://api.anthropic.com`.

       ```json
       {
         "name": "swa-prod-my-service-account",
         "issuer_id": "fdis_...",
         "match": {
           "subject_prefix": "spiffe://prod.example.com/k8s-nodegroup/ns/my-namespace/sa/my-service-account",
           "audience": "https://api.anthropic.com"
         },
         "target": {
           "type": "service_account",
           "service_account_id": "svac_..."
         },
         "workspace_id": "wrkspc_...",
         "oauth_scope": "workspace:developer",
         "token_lifetime_seconds": 600
       }
       ```

    3. **Service account:** Choose the service account that your workload acts as.

    The wizard creates the rule and shows a test snippet. Copy the IDs from the snippet for step 6.
  </Step>

  <Step title="Run spiffe-helper">
    <Warning>
      Any process that can read the token file can call the Claude API as your workload. Make the file readable only by your workload.
    </Warning>

    spiffe-helper fetches a JWT-SVID from the SWA Agent, writes it to a file, and replaces it before it expires.

    <Tabs>
      <Tab title="Kubernetes">
        Create `helper.conf` with the SWA Agent socket and the Anthropic audience:

        ```text helper.conf
        agent_address = "/tmp/swa-agent/public/api.sock"
        # The JWT-SVID file is written under cert_dir
        cert_dir      = "/run/swa-agent/anthropic"
        daemon_mode   = true

        jwt_svids = [{
            jwt_audience       = "https://api.anthropic.com"
            jwt_svid_file_name = "token"
        }]
        ```

        Then, add spiffe-helper to your pod:

        1. Add a sidecar container that runs `spiffe-helper -config helper.conf` as the same user as your workload. Mount `helper.conf` in its working directory, for example from a ConfigMap.
        2. To keep the token off disk, mount a memory-backed `emptyDir` volume (`medium: Memory`) at `/run/swa-agent/anthropic` in both the sidecar and your application container.
        3. Use a `hostPath` volume to mount `/tmp/swa-agent/public` at the same path in the sidecar. Mount this directory instead of the socket file, so the mount keeps working when the SWA Agent restarts.
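
        Put together, the three steps might look like this minimal pod spec. The pod, volume, and ConfigMap names, both images, user ID `1000`, and the `/etc/spiffe-helper` path are hypothetical. It also assumes `spiffe-helper` is on the sidecar image’s `PATH`.

        ```yaml pod.yaml
        apiVersion: v1
        kind: Pod
        metadata:
          name: my-workload # hypothetical
          namespace: my-namespace
        spec:
          serviceAccountName: my-service-account
          securityContext:
            runAsUser: 1000 # hypothetical; both containers run as this user
          containers:
            - name: app
              image: registry.example.com/my-app:1.0 # hypothetical
              volumeMounts:
                - name: token
                  mountPath: /run/swa-agent/anthropic
                  readOnly: true
            - name: spiffe-helper
              image: registry.example.com/spiffe-helper:1.0 # hypothetical
              command: ["spiffe-helper", "-config", "helper.conf"]
              workingDir: /etc/spiffe-helper # hypothetical; holds helper.conf
              volumeMounts:
                - name: helper-config
                  mountPath: /etc/spiffe-helper
                  readOnly: true
                - name: token
                  mountPath: /run/swa-agent/anthropic
                - name: swa-agent-socket
                  mountPath: /tmp/swa-agent/public
          volumes:
            - name: helper-config
              configMap:
                name: spiffe-helper-config # hypothetical; has a helper.conf key
            - name: token
              emptyDir:
                medium: Memory # keeps the token off disk
            - name: swa-agent-socket
              hostPath:
                path: /tmp/swa-agent/public # the directory, not the socket file
                type: Directory
        ```

        With this layout, the application container can start before the first token is written, so it may need to wait for the file.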
      </Tab>

      <Tab title="VMs and bare metal">
        Create `helper.conf` with the SWA Agent socket and the Anthropic audience. To keep the token off disk, use a tmpfs directory for `cert_dir`:

        ```text helper.conf
        agent_address = "/run/swa-agent/api.sock"
        # The JWT-SVID file is written under cert_dir
        cert_dir      = "/run/swa-agent/anthropic"
        daemon_mode   = true

        jwt_svids = [{
            jwt_audience       = "https://api.anthropic.com"
            jwt_svid_file_name = "token"
        }]
        ```

        Then, add a system service that runs `spiffe-helper -config helper.conf` as the same user as your workload. Have the service create `cert_dir` when it starts, because a reboot clears tmpfs. In systemd, set `RuntimeDirectory=swa-agent/anthropic` and `RuntimeDirectoryMode=0700`.
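
        A minimal systemd unit might look like this. The `myapp` user, the `/etc/spiffe-helper` directory, and the binary path are hypothetical, so replace them with your own values.

        ```text spiffe-helper.service
        [Unit]
        Description=spiffe-helper for the Anthropic JWT-SVID

        [Service]
        # Hypothetical: the user your workload runs as
        User=myapp
        # Hypothetical: the directory that holds helper.conf
        WorkingDirectory=/etc/spiffe-helper
        # Hypothetical: where the binary is installed
        ExecStart=/usr/local/bin/spiffe-helper -config helper.conf
        # Creates /run/swa-agent/anthropic, owned by User, on every start
        RuntimeDirectory=swa-agent/anthropic
        RuntimeDirectoryMode=0700
        Restart=on-failure

        [Install]
        WantedBy=multi-user.target
        ```

        By default, systemd removes the `anthropic` directory when the service stops, which also removes the token.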
      </Tab>
    </Tabs>

    Check that your workload can read the `token` file in `cert_dir`.
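
One way to check is this sketch, run as your workload’s user. The `check_token_file` helper is hypothetical. It assumes a POSIX host and looks only at the file’s own mode bits, not at its parent directory or ACLs.

```python
import os
import stat


def check_token_file(path: str) -> list:
    """Hypothetical helper: return a list of problems without printing the token."""
    try:
        with open(path, encoding="utf-8") as token_file:
            token = token_file.read().strip()
    except OSError as error:
        return [f"can't read {path}: {error.strerror}"]

    problems = []
    # A signed JWT has three dot-separated parts: header, payload, and signature.
    if token.count(".") != 2:
        problems.append("the file doesn't look like a JWT")
    mode = stat.S_IMODE(os.stat(path).st_mode)
    # Flag any permission bit granted to the group or to other users.
    if mode & (stat.S_IRWXG | stat.S_IRWXO):
        problems.append(f"mode {mode:o} gives access beyond the file's owner")
    return problems


print(check_token_file("/run/swa-agent/anthropic/token") or "OK")
```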
  </Step>

  <Step title="Set the environment variables">
    To point the SDK at your rule and token file, set these [environment variables](https://platform.claude.com/docs/en/manage-claude/wif-reference#environment-variables) on your workload:

    | Variable | Value |
    | ----- | ----- |
    | `ANTHROPIC_FEDERATION_RULE_ID` | Your federation rule’s ID |
    | `ANTHROPIC_ORGANIZATION_ID` | Your organization’s ID |
    | `ANTHROPIC_SERVICE_ACCOUNT_ID` | Your Anthropic service account’s ID |
    | `ANTHROPIC_WORKSPACE_ID` | Your workspace’s ID |
    | `ANTHROPIC_IDENTITY_TOKEN_FILE` | `/run/swa-agent/anthropic/token` |
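
To catch a missing value before the first API call, you could run a preflight check like this sketch. The `missing_variables` helper is hypothetical, and it treats an empty value the same as an unset one.

```python
import os

REQUIRED = (
    "ANTHROPIC_FEDERATION_RULE_ID",
    "ANTHROPIC_ORGANIZATION_ID",
    "ANTHROPIC_SERVICE_ACCOUNT_ID",
    "ANTHROPIC_WORKSPACE_ID",
    "ANTHROPIC_IDENTITY_TOKEN_FILE",
)


def missing_variables(env=os.environ) -> list:
    """Hypothetical helper: list the variables that are unset or empty."""
    return [name for name in REQUIRED if not env.get(name)]


missing = missing_variables()
print("Missing: " + ", ".join(missing) if missing else "All variables are set")
```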
  </Step>

  <Step title="Call the Claude API">
    Run this sample where your workload runs. The SDK rereads the token file each time it needs a new access token.

    <CodeGroup>
      ```bash cURL
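      # Read the JWT-SVID that spiffe-helper writes.
      JWT=$(cat "$ANTHROPIC_IDENTITY_TOKEN_FILE")

      # Exchange the JWT-SVID for an Anthropic access token.
      ACCESS_TOKEN=$(curl -sS https://api.anthropic.com/v1/oauth/token \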
        -H "content-type: application/json" \
        -d @- <<JSON | jq -r .access_token
      {
        "grant_type": "urn:ietf:params:oauth:grant-type:jwt-bearer",
        "assertion": "$JWT",
        "federation_rule_id": "$ANTHROPIC_FEDERATION_RULE_ID",
        "organization_id": "$ANTHROPIC_ORGANIZATION_ID",
        "service_account_id": "$ANTHROPIC_SERVICE_ACCOUNT_ID",
        "workspace_id": "$ANTHROPIC_WORKSPACE_ID"
      }
      JSON
      )

      curl https://api.anthropic.com/v1/messages \
        -H "authorization: Bearer $ACCESS_TOKEN" \
        -H "anthropic-version: 2026-10-21" \
        -H "content-type: application/json" \
        -d '{
          "model": "claude-opus-5-6",
          "max_tokens": 1024,
          "messages": [{"role": "user", "content": "Hello, Claude"}]
        }'
      ```

      ```bash CLI
      # Reads the JWT-SVID that spiffe-helper writes to
      # ANTHROPIC_IDENTITY_TOKEN_FILE, plus ANTHROPIC_FEDERATION_RULE_ID,
      # ANTHROPIC_ORGANIZATION_ID, and ANTHROPIC_SERVICE_ACCOUNT_ID.
      # For a rule enabled for all workspaces or more than one, set ANTHROPIC_PROFILE
      # to a federation profile that sets workspace_id.
      ant messages create \
        --model claude-opus-5-6 \
        --max-tokens 1024 \
        --message '{role: user, content: "Hello, Claude"}'
      ```

      ```python Python
      import anthropic

      # Reads the JWT-SVID that spiffe-helper writes to
      # ANTHROPIC_IDENTITY_TOKEN_FILE, plus ANTHROPIC_FEDERATION_RULE_ID,
      # ANTHROPIC_ORGANIZATION_ID, ANTHROPIC_SERVICE_ACCOUNT_ID, and ANTHROPIC_WORKSPACE_ID.
      client = anthropic.Anthropic()

      message = client.messages.create(
          model="claude-opus-5-6",
          max_tokens=1024,
          messages=[{"role": "user", "content": "Hello, Claude"}],
      )
      print(next(block.text for block in message.content if block.type == "text"))
      ```

      ```typescript TypeScript
      import Anthropic from "@anthropic-ai/sdk";

      // Reads the JWT-SVID that spiffe-helper writes to
      // ANTHROPIC_IDENTITY_TOKEN_FILE, plus ANTHROPIC_FEDERATION_RULE_ID,
      // ANTHROPIC_ORGANIZATION_ID, ANTHROPIC_SERVICE_ACCOUNT_ID, and ANTHROPIC_WORKSPACE_ID.
      const client = new Anthropic();

      const message = await client.messages.create({
        model: "claude-opus-5-6",
        max_tokens: 1024,
        messages: [{ role: "user", content: "Hello, Claude" }]
      });
      for (const block of message.content) {
        if (block.type === "text") {
          console.log(block.text);
        }
      }
      ```

      ```csharp C#
      using Anthropic;
      using Anthropic.Models.Messages;

      // Reads the JWT-SVID that spiffe-helper writes to
      // ANTHROPIC_IDENTITY_TOKEN_FILE, plus ANTHROPIC_FEDERATION_RULE_ID,
      // ANTHROPIC_ORGANIZATION_ID, ANTHROPIC_SERVICE_ACCOUNT_ID, and ANTHROPIC_WORKSPACE_ID.
      AnthropicClient client = new();

      var message = await client.Messages.Create(new()
      {
          Model = Model.ClaudeOpus5_6,
          MaxTokens = 1024,
          Messages = [new UserMessageParam { Content = "Hello, Claude" }],
      });
      foreach (var block in message.Content)
      {
          if (block.Value is TextBlock textBlock)
          {
              Console.WriteLine(textBlock.Text);
          }
      }
      ```

      ```go Go
      package main

      import (
      	"context"
      	"fmt"

      	"github.com/anthropics/anthropic-sdk-go/v2"
      )

      func main() {
      	// Reads the JWT-SVID that spiffe-helper writes to
      	// ANTHROPIC_IDENTITY_TOKEN_FILE, plus ANTHROPIC_FEDERATION_RULE_ID,
      	// ANTHROPIC_ORGANIZATION_ID, ANTHROPIC_SERVICE_ACCOUNT_ID, and ANTHROPIC_WORKSPACE_ID.
      	client := anthropic.NewClient()

      	message, err := client.Messages.New(context.TODO(), anthropic.MessageNewParams{
      		Model:     anthropic.ModelClaudeOpus5_6,
      		MaxTokens: 1024,
      		Messages: []anthropic.MessageParam{
      			anthropic.NewUserMessage(anthropic.NewTextBlock("Hello, Claude")),
      		},
      	})
      	if err != nil {
      		panic(err)
      	}
      	for _, block := range message.Content {
      		if textBlock, ok := block.AsAny().(anthropic.TextBlock); ok {
      			fmt.Println(textBlock.Text)
      			break
      		}
      	}
      }
      ```

      ```java Java
      import com.anthropic.client.AnthropicClient;
      import com.anthropic.client.okhttp.AnthropicOkHttpClient;
      import com.anthropic.models.messages.MessageCreateParams;
      import com.anthropic.models.messages.Model;

      void main() {
          // Reads the JWT-SVID that spiffe-helper writes to
          // ANTHROPIC_IDENTITY_TOKEN_FILE, plus ANTHROPIC_FEDERATION_RULE_ID,
          // ANTHROPIC_ORGANIZATION_ID, ANTHROPIC_SERVICE_ACCOUNT_ID, and ANTHROPIC_WORKSPACE_ID.
          AnthropicClient client = AnthropicOkHttpClient.fromEnv();

          var message = client.messages().create(MessageCreateParams.builder()
              .model(Model.CLAUDE_OPUS_5_6)
              .maxTokens(1024)
              .addUserMessage("Hello, Claude")
              .build());

          message.content().stream()
              .flatMap(block -> block.text().stream())
              .forEach(textBlock -> IO.println(textBlock.text()));
      }
      ```

      ```php PHP
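      <?php

      require __DIR__ . '/vendor/autoload.php';

      use Anthropic\Client;
      use Anthropic\Messages\Model;

      // Reads the JWT-SVID that spiffe-helper writes to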
      // ANTHROPIC_IDENTITY_TOKEN_FILE, plus ANTHROPIC_FEDERATION_RULE_ID,
      // ANTHROPIC_ORGANIZATION_ID, ANTHROPIC_SERVICE_ACCOUNT_ID, and ANTHROPIC_WORKSPACE_ID.
      $client = new Client();

      $message = $client->messages->create(
          model: Model::CLAUDE_OPUS_5_6,
          maxTokens: 1024,
          messages: [['role' => 'user', 'content' => 'Hello, Claude']],
      );
      foreach ($message->content as $block) {
          if ($block instanceof \Anthropic\Messages\TextBlock) {
              echo $block->text, PHP_EOL;
          }
      }
      ```

      ```ruby Ruby
      require "anthropic"

      # Reads the JWT-SVID that spiffe-helper writes to
      # ANTHROPIC_IDENTITY_TOKEN_FILE, plus ANTHROPIC_FEDERATION_RULE_ID,
      # ANTHROPIC_ORGANIZATION_ID, ANTHROPIC_SERVICE_ACCOUNT_ID, and ANTHROPIC_WORKSPACE_ID.
      client = Anthropic::Client.new

      message = client.messages.create(
        model: Anthropic::Model::CLAUDE_OPUS_5_6,
        max_tokens: 1024,
        messages: [{ role: "user", content: "Hello, Claude" }]
      )
      message.content.each do |block|
        puts block.text if block.is_a?(Anthropic::Models::TextBlock)
      end
      ```

      ```rust Rust
      use anthropic::{
          Client,
          types::messages::{MessageCreateParams, MessageParam, Model},
      };

      #[tokio::main]
      async fn main() -> anyhow::Result<()> {
          // Reads the JWT-SVID that spiffe-helper writes to
          // ANTHROPIC_IDENTITY_TOKEN_FILE, plus ANTHROPIC_FEDERATION_RULE_ID,
          // ANTHROPIC_ORGANIZATION_ID, ANTHROPIC_SERVICE_ACCOUNT_ID, and ANTHROPIC_WORKSPACE_ID.
          let client = Client::from_env()?;

          let question = MessageParam::user("Hello, Claude");
          let params = MessageCreateParams::builder()
              .model(Model::ClaudeOpus5_6)
              .max_tokens(1024)
              .messages([question])
              .build();
          let message = client.messages().create(&params).await?;
          println!("{}", message.text());
          Ok(())
      }
      ```
    </CodeGroup>
  </Step>

  <Step title="Check the result">
    Your setup works if Claude replies and the [**Authentication events**](https://platform.claude.com/keys/workload-identity?tab=history) tab in the Claude Console shows a successful exchange. If not, see [SWA troubleshooting](https://platform.claude.com/docs/en/manage-claude/wif-providers/idira-swa#troubleshooting).
  </Step>
</Steps>

## Use a token provider instead of a file

To keep the JWT-SVID in memory, pass the SDK a token provider: a function that fetches the JWT-SVID from the SWA Agent. This approach needs a third-party [SPIFFE library](https://spiffe.io/docs/latest/deploying/libraries/) and isn’t available in every language.

These steps replace steps 5–8 of [Connect your workload](https://platform.claude.com/docs/en/manage-claude/wif-providers/idira-swa#connect-your-workload). Your rule must match your workload’s SPIFFE ID, which can differ from spiffe-helper’s.

<Steps>
  <Step title="Connect to the SWA Agent socket">
    <Warning>
      Any process that can fetch your workload’s JWT-SVID can call the Claude API as your workload. Limit which processes can reach the socket.
    </Warning>

    In Kubernetes, use a `hostPath` volume to mount `/tmp/swa-agent/public` at the same path in your application container. Then, point the client library at the socket:

    ```bash
    export SPIFFE_ENDPOINT_SOCKET="unix:///tmp/swa-agent/public/api.sock"
    ```

    On VMs and bare metal, use `unix:///run/swa-agent/api.sock` instead.
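
To confirm the mount before you add a client library, you could try connecting to the socket, as in this sketch. The `can_connect` helper is hypothetical. A successful connection only shows that the socket is reachable, not that SWA issues your workload a JWT-SVID.

```python
import os
import socket
from urllib.parse import urlparse


def can_connect(endpoint: str) -> bool:
    """Hypothetical helper: try to open the Unix socket named by a unix:// URL."""
    parsed = urlparse(endpoint)
    if parsed.scheme != "unix":
        raise ValueError(f"expected a unix:// URL, got {endpoint!r}")
    with socket.socket(socket.AF_UNIX, socket.SOCK_STREAM) as sock:
        sock.settimeout(2)
        try:
            sock.connect(parsed.path)
        except OSError:
            # Covers a missing socket, no permission, or no listening agent.
            return False
    return True


# Falls back to the Kubernetes path if the variable isn't set.
endpoint = os.environ.get("SPIFFE_ENDPOINT_SOCKET", "unix:///tmp/swa-agent/public/api.sock")
print(can_connect(endpoint))
```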
  </Step>

  <Step title="Point the SDK at your rule">
    Set `ANTHROPIC_FEDERATION_RULE_ID`, `ANTHROPIC_ORGANIZATION_ID`, `ANTHROPIC_SERVICE_ACCOUNT_ID`, and `ANTHROPIC_WORKSPACE_ID` on your workload.
  </Step>

  <Step title="Call the Claude API with the provider">
    Run this sample where your workload runs. The SDK calls the provider each time it needs a new access token.

    <CodeGroup exclude="shell, java, php, ruby">
      <CodeGroupItem language="cURL">
        A token provider is an SDK feature, so a curl request can’t use one. Use a token file, as in [Connect your workload](https://platform.claude.com/docs/en/manage-claude/wif-providers/idira-swa#connect-your-workload).
      </CodeGroupItem>

      <CodeGroupItem language="CLI">
        The `ant` CLI has no token provider. Use a token file, as in [Connect your workload](https://platform.claude.com/docs/en/manage-claude/wif-providers/idira-swa#connect-your-workload).
      </CodeGroupItem>

      ```python Python
      import os

      import anthropic
      from anthropic import WorkloadIdentityCredentials
      from spiffe import JwtSource  # pip install spiffe

      AUDIENCE = "https://api.anthropic.com"

      # Connects to the SWA Agent socket at SPIFFE_ENDPOINT_SOCKET.
      jwt_source = JwtSource()


      def fetch_jwt_svid() -> str:
          svid = jwt_source.fetch_svid(audience={AUDIENCE})  # audience is a set of strings
          return svid.token


      client = anthropic.Anthropic(
          credentials=WorkloadIdentityCredentials(
              identity_token_provider=fetch_jwt_svid,
              federation_rule_id=os.environ["ANTHROPIC_FEDERATION_RULE_ID"],
              organization_id=os.environ["ANTHROPIC_ORGANIZATION_ID"],
              service_account_id=os.environ["ANTHROPIC_SERVICE_ACCOUNT_ID"],
              workspace_id=os.environ.get("ANTHROPIC_WORKSPACE_ID"),
          ),
      )

      message = client.messages.create(
          model="claude-opus-5-6",
          max_tokens=1024,
          messages=[{"role": "user", "content": "Hello, Claude"}],
      )
      print(next(block.text for block in message.content if block.type == "text"))
      ```

      ```typescript TypeScript
      import Anthropic from "@anthropic-ai/sdk";
      import { oidcFederationProvider } from "@anthropic-ai/sdk/lib/credentials/oidc-federation";
      import { SpiffeClient } from "@jeengbe/spiffe"; // npm install @jeengbe/spiffe

      const AUDIENCE = "https://api.anthropic.com";

      // Connects to the SWA Agent socket at SPIFFE_ENDPOINT_SOCKET.
      const spiffe = new SpiffeClient();

      const client = new Anthropic({
        credentials: oidcFederationProvider({
          identityTokenProvider: () => spiffe.getJwt(AUDIENCE),
          federationRuleId: process.env.ANTHROPIC_FEDERATION_RULE_ID!,
          organizationId: process.env.ANTHROPIC_ORGANIZATION_ID!,
          serviceAccountId: process.env.ANTHROPIC_SERVICE_ACCOUNT_ID,
          workspaceId: process.env.ANTHROPIC_WORKSPACE_ID,
          baseURL: "https://api.anthropic.com",
          fetch
        })
      });

      const message = await client.messages.create({
        model: "claude-opus-5-6",
        max_tokens: 1024,
        messages: [{ role: "user", content: "Hello, Claude" }]
      });
      for (const block of message.content) {
        if (block.type === "text") {
          console.log(block.text);
        }
      }
      ```

      ```csharp C#
      using Anthropic;
      using Anthropic.Core;
      using Anthropic.Credentials;
      using Anthropic.Models.Messages;
      using Spiffe.Grpc; // dotnet add package Spiffe
      using Spiffe.Svid.Jwt;
      using Spiffe.WorkloadApi;

      // Connects to the SWA Agent socket at SPIFFE_ENDPOINT_SOCKET.
      using var channel = GrpcChannelFactory.CreateChannel(
          Environment.GetEnvironmentVariable("SPIFFE_ENDPOINT_SOCKET")!);

      var credentials = new WorkloadIdentityCredentials(new WorkloadIdentityOptions
      {
          IdentityTokenProvider = new JwtSvidProvider(WorkloadApiClient.Create(channel)),
          FederationRuleId = Environment.GetEnvironmentVariable("ANTHROPIC_FEDERATION_RULE_ID")!,
          OrganizationId = Environment.GetEnvironmentVariable("ANTHROPIC_ORGANIZATION_ID"),
          ServiceAccountId = Environment.GetEnvironmentVariable("ANTHROPIC_SERVICE_ACCOUNT_ID"),
          WorkspaceId = Environment.GetEnvironmentVariable("ANTHROPIC_WORKSPACE_ID"),
      });
      AnthropicClient client = new(new ClientOptions { Credentials = credentials });

      var message = await client.Messages.Create(new()
      {
          Model = Model.ClaudeOpus5_6,
          MaxTokens = 1024,
          Messages = [new UserMessageParam { Content = "Hello, Claude" }],
      });
      foreach (var block in message.Content)
      {
          if (block.Value is TextBlock textBlock)
          {
              Console.WriteLine(textBlock.Text);
          }
      }

      class JwtSvidProvider(IWorkloadApiClient workloadApi) : IIdentityTokenProvider
      {
          public async Task<string> GetIdentityTokenAsync(CancellationToken cancellationToken = default)
          {
              var request = new JwtSvidParams(
                  audience: "https://api.anthropic.com", extraAudiences: [], subject: null);
              var svids = await workloadApi.FetchJwtSvidsAsync(request, cancellationToken);
              return svids[0].Token;
          }
      }
      ```

      ```go Go
      package main

      import (
      	"context"
      	"fmt"
      	"os"

      	"github.com/anthropics/anthropic-sdk-go/v2"
      	"github.com/anthropics/anthropic-sdk-go/v2/option"
      	"github.com/spiffe/go-spiffe/v2/svid/jwtsvid"
      	"github.com/spiffe/go-spiffe/v2/workloadapi"
      )

      func main() {
      	const audience = "https://api.anthropic.com"

      	ctx := context.Background()
      	// Connects to the SWA Agent socket at SPIFFE_ENDPOINT_SOCKET.
      	source, err := workloadapi.NewJWTSource(ctx)
      	if err != nil {
      		panic(err)
      	}
      	defer source.Close()

      	fetchJWTSVID := func(ctx context.Context) (string, error) {
      		svid, err := source.FetchJWTSVID(ctx, jwtsvid.Params{Audience: audience})
      		if err != nil {
      			return "", err
      		}
      		return svid.Marshal(), nil
      	}

      	client := anthropic.NewClient(
      		option.WithFederationTokenProvider(fetchJWTSVID, option.FederationOptions{
      			FederationRuleID: os.Getenv("ANTHROPIC_FEDERATION_RULE_ID"),
      			OrganizationID:   os.Getenv("ANTHROPIC_ORGANIZATION_ID"),
      			ServiceAccountID: os.Getenv("ANTHROPIC_SERVICE_ACCOUNT_ID"),
      			WorkspaceID:      os.Getenv("ANTHROPIC_WORKSPACE_ID"),
      		}),
      	)

      	message, err := client.Messages.New(ctx, anthropic.MessageNewParams{
      		Model:     anthropic.ModelClaudeOpus5_6,
      		MaxTokens: 1024,
      		Messages: []anthropic.MessageParam{
      			anthropic.NewUserMessage(anthropic.NewTextBlock("Hello, Claude")),
      		},
      	})
      	if err != nil {
      		panic(err)
      	}
      	for _, block := range message.Content {
      		if textBlock, ok := block.AsAny().(anthropic.TextBlock); ok {
      			fmt.Println(textBlock.Text)
      			break
      		}
      	}
      }
      ```

      <CodeGroupItem language="Java">
        The Java SDK has no token provider. Use a token file, as in [Connect your workload](https://platform.claude.com/docs/en/manage-claude/wif-providers/idira-swa#connect-your-workload).
      </CodeGroupItem>

      <CodeGroupItem language="PHP">
        The token provider needs a SPIFFE Workload API client library in PHP. If you don’t have one, use a token file, as in [Connect your workload](https://platform.claude.com/docs/en/manage-claude/wif-providers/idira-swa#connect-your-workload).
      </CodeGroupItem>

      <CodeGroupItem language="Ruby">
        The token provider needs a SPIFFE Workload API client library in Ruby. If you don’t have one, use a token file, as in [Connect your workload](https://platform.claude.com/docs/en/manage-claude/wif-providers/idira-swa#connect-your-workload).
      </CodeGroupItem>

      ```rust Rust
      // cargo add anyhow spiffe --features spiffe/jwt-source
      // cargo add tokio --features macros,rt-multi-thread
      use std::env;

      use anthropic::{
          ClientBuilder,
          credentials::{IdentityToken, WorkloadIdentity},
          types::messages::{MessageCreateParams, MessageParam, Model},
      };
      use spiffe::JwtSource;

      const AUDIENCE: &str = "https://api.anthropic.com";

      #[tokio::main]
      async fn main() -> anyhow::Result<()> {
          // Connects to the SWA Agent socket at SPIFFE_ENDPOINT_SOCKET.
          let source = JwtSource::new().await?;
          let identity_token = IdentityToken::from_fn(async move || {
              let svid = source.fetch_jwt_svid([AUDIENCE]).await?;
              anyhow::Ok(svid.token().to_owned())
          });

          let workload = WorkloadIdentity::builder()
              .identity_token(identity_token)
              .federation_rule_id(env::var("ANTHROPIC_FEDERATION_RULE_ID")?)
              .organization_id(env::var("ANTHROPIC_ORGANIZATION_ID")?)
              .service_account_id(env::var("ANTHROPIC_SERVICE_ACCOUNT_ID")?)
              .workspace_id(env::var("ANTHROPIC_WORKSPACE_ID").unwrap_or_default())
              .build();
          let client = ClientBuilder::from_env().credentials(workload).build()?;

          let question = MessageParam::user("Hello, Claude");
          let params = MessageCreateParams::builder()
              .model(Model::ClaudeOpus5_6)
              .max_tokens(1024)
              .messages([question])
              .build();
          let message = client.messages().create(&params).await?;
          println!("{}", message.text());
          Ok(())
      }
      ```
    </CodeGroup>

    Your setup works if Claude replies. If not, see [SWA troubleshooting](https://platform.claude.com/docs/en/manage-claude/wif-providers/idira-swa#troubleshooting).
  </Step>
</Steps>

## Scope your rule

To limit which workloads get access, keep each rule as narrow as you can:

* **Match the full SPIFFE ID:** Use `*` in `subject_prefix` only if [part of the ID changes](https://platform.claude.com/docs/en/manage-claude/wif-providers/idira-swa#if-your-spiffe-id-includes-a-pod-or-container-name).
* **Request only the Anthropic audience:** If a JWT-SVID also lists another service’s audience, that service could present it to Anthropic. If you leave `audience` out of a rule, the rule still checks for `https://api.anthropic.com`.
* **Use one rule for each Anthropic service account:** To add a workload with different access, create a new rule and service account.
* **Limit how long access tokens last:** Set `token_lifetime_seconds` on the rule. For what else limits the lifetime and how the SDK refreshes the token, see [Token lifetime and refresh](https://platform.claude.com/docs/en/manage-claude/workload-identity-federation#token-lifetime-and-refresh).
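
If you keep your rule definitions as JSON, a small lint can flag broad rules before you apply them. This sketch assumes the rule shape from [Connect your workload](https://platform.claude.com/docs/en/manage-claude/wif-providers/idira-swa#connect-your-workload). The `scope_warnings` helper and the sample rule are hypothetical, and the lint can’t see which audiences a workload requests.

```python
from collections import Counter

ANTHROPIC_AUDIENCE = "https://api.anthropic.com"


def scope_warnings(rules: list) -> list:
    """Hypothetical helper: flag rules that are broader than they need to be."""
    warnings = []
    for rule in rules:
        name, match = rule["name"], rule["match"]
        # Treat a missing subject_prefix like a wildcard.
        if match.get("subject_prefix", "*").endswith("*"):
            warnings.append(f"{name}: doesn't match a full SPIFFE ID")
        # A rule without audience still checks for the Anthropic audience.
        if match.get("audience", ANTHROPIC_AUDIENCE) != ANTHROPIC_AUDIENCE:
            warnings.append(f"{name}: uses a different audience")
        if "token_lifetime_seconds" not in rule:
            warnings.append(f"{name}: doesn't set token_lifetime_seconds")
    targets = Counter(rule["target"]["service_account_id"] for rule in rules)
    for account, count in targets.items():
        if count > 1:
            warnings.append(f"{account}: targeted by {count} rules")
    return warnings


# Assumption: a hypothetical, deliberately broad rule.
broad_rule = {
    "name": "swa-prod-broad",
    "match": {"subject_prefix": "spiffe://prod.example.com/k8s-nodegroup/*"},
    "target": {"type": "service_account", "service_account_id": "svac_..."},
}
for warning in scope_warnings([broad_rule]):
    print(warning)
# swa-prod-broad: doesn't match a full SPIFFE ID
# swa-prod-broad: doesn't set token_lifetime_seconds
```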

## Troubleshooting

The [**Authentication events**](https://platform.claude.com/keys/workload-identity?tab=history) tab in the Claude Console shows your workload’s token exchanges.

### The exchange fails

If you get a `401` `authentication_error`, find the reason on the **Authentication events** tab, then apply its fix:

| Reason | Fix |
| ----- | ----- |
| `jwt_issuer_mismatch` | If `iss` is your SWA trust domain’s issuer URL, set your federation issuer’s `issuer_url` to that exact value, including any trailing slash. |
| `jwt_kid_not_in_jwks` | Check that your rule’s issuer has the SWA issuer URL, not your Kubernetes cluster’s. If the URL is right, see [Key rotation and caching](https://platform.claude.com/docs/en/manage-claude/wif-reference#key-rotation-and-caching). |
| `match_subject_prefix` | If `sub` is the SPIFFE ID of your workload or its spiffe-helper, update `subject_prefix` to match it. |
| `jwt_lifetime_too_long` | Lower the trust domain’s `jwt.token_ttl`, or raise the issuer’s maximum lifetime in the Claude Console. |

To see your JWT-SVID’s `iss` and `sub`, [check the claims](https://platform.claude.com/docs/en/manage-claude/wif-providers/idira-swa#check-the-claims).

For other reasons, see [Troubleshoot a failed exchange](https://platform.claude.com/docs/en/manage-claude/wif-reference#troubleshoot-a-failed-exchange). For errors before the exchange, such as a missing token file, see [Common SDK-side failures](https://platform.claude.com/docs/en/manage-claude/wif-reference#common-sdk-side-failures).

### Claude replies but no exchange appears

The SDK used another credential instead of your federation rule. Unset `ANTHROPIC_API_KEY` and `ANTHROPIC_AUTH_TOKEN`, then try again. For the full order in which the SDK picks a credential, see [Credential precedence](https://platform.claude.com/docs/en/manage-claude/wif-reference#credential-precedence).
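
To see whether either variable is set where your workload runs, you could use this sketch. The `competing_credentials` helper is hypothetical and covers only these two variables, not credentials passed in code.

```python
import os

OTHER_CREDENTIALS = ("ANTHROPIC_API_KEY", "ANTHROPIC_AUTH_TOKEN")


def competing_credentials(env=os.environ) -> list:
    """Hypothetical helper: return the names of set variables, never their values."""
    return [name for name in OTHER_CREDENTIALS if name in env]


found = competing_credentials()
print("Unset: " + ", ".join(found) if found else "Neither variable is set")
```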

### Check the claims

To see what SWA issues your workload, decode a JWT-SVID where the workload runs. In Kubernetes, use `kubectl exec` in your application container. On VMs and bare metal, run the command as your workload’s user.

<Warning>
  Don’t paste a JWT-SVID into a web-based decoder. It’s a live credential.
</Warning>

If you use spiffe-helper, decode the token file with `jq`:

```bash
jq -rR 'split(".")[1] | gsub("-";"+") | gsub("_";"/") | @base64d | fromjson
  | {iss, sub, aud, lifetime: (.exp - .iat)}' "$ANTHROPIC_IDENTITY_TOKEN_FILE"
```

If you use a token provider, set `SPIFFE_ENDPOINT_SOCKET`, then fetch and decode a JWT-SVID. If you run this from a debug container or host shell that your node group’s policy doesn’t match, SWA doesn’t issue one. This example uses [py-spiffe](https://github.com/HewlettPackard/py-spiffe):

```bash
python3 - <<'PY'
import base64, json
from spiffe import JwtSource

with JwtSource() as source:
    svid = source.fetch_svid(audience={"https://api.anthropic.com"})
payload = svid.token.split(".")[1]
claims = json.loads(base64.urlsafe_b64decode(payload + "=" * (-len(payload) % 4)))
print("iss:", claims["iss"])
print("sub:", claims["sub"])
print("aud:", claims["aud"])
print("lifetime (seconds):", claims["exp"] - claims["iat"])
PY
```

If you can’t run Python there, make a test call and read the claims on the [**Authentication events**](https://platform.claude.com/keys/workload-identity?tab=history) tab instead.

Compare the output with these values:

| Field | Expected value |
| ----- | ----- |
| `iss` | The issuer URL you registered |
| `sub` | The SPIFFE ID your rule matches |
| `aud` | Contains `https://api.anthropic.com` |
| `lifetime` | `3600` or less, unless you raised the issuer’s maximum |

If `aud` doesn’t match, request the JWT-SVID with the Anthropic audience. For the other fields, use the fixes in [The exchange fails](https://platform.claude.com/docs/en/manage-claude/wif-providers/idira-swa#the-exchange-fails).
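
The comparison can be sketched as a script that names the fields that don’t match. The `decode_claims` and `failed_fields` helpers are hypothetical. The sketch assumes your rule matches the full SPIFFE ID, and it doesn’t verify the token’s signature.

```python
import base64
import json
import os


def decode_claims(token: str) -> dict:
    """Hypothetical helper: decode the JWT payload without verifying the signature."""
    payload = token.strip().split(".")[1]
    # JWTs omit base64 padding, so add it back before decoding.
    return json.loads(base64.urlsafe_b64decode(payload + "=" * (-len(payload) % 4)))


def failed_fields(claims: dict, issuer: str, subject: str, max_lifetime: int = 3600) -> list:
    """Hypothetical helper: return the fields that differ from the expected values."""
    aud = claims["aud"]
    # The aud claim can be a single string or a list of strings.
    audiences = [aud] if isinstance(aud, str) else aud
    checks = {
        "iss": claims["iss"] == issuer,
        "sub": claims["sub"] == subject,
        "aud": "https://api.anthropic.com" in audiences,
        "lifetime": claims["exp"] - claims["iat"] <= max_lifetime,
    }
    return [field for field, passed in checks.items() if not passed]


token_path = os.environ.get("ANTHROPIC_IDENTITY_TOKEN_FILE")
if token_path:
    with open(token_path, encoding="utf-8") as token_file:
        claims = decode_claims(token_file.read())
    # Replace these placeholder values with your issuer URL and SPIFFE ID.
    failed = failed_fields(
        claims,
        issuer="https://acme.secretsmgr.cyberark.cloud/api/swa/trust-domains/prod.example.com",
        subject="spiffe://prod.example.com/k8s-nodegroup/ns/my-namespace/sa/my-service-account",
    )
    print(failed or "OK")
```

If you raised the issuer’s maximum lifetime, pass that value as `max_lifetime`.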

## Special cases

These cases change the issuer or rule that you create.

### If you use a custom SPIFFE ID template

Create the rule with the ID you expect from your template, then [check the claims](https://platform.claude.com/docs/en/manage-claude/wif-providers/idira-swa#check-the-claims) to confirm it.

### If your SPIFFE ID includes a pod or container name

<Warning>
  If `subject_prefix` ends in `*`, every workload whose SPIFFE ID starts with that prefix gets access.
</Warning>

If the ID ends with a pod or container name, replace that part of `subject_prefix` with `*`, as in `spiffe://prod.example.com/k8s-nodegroup/ns/my-namespace/sa/my-service-account/*`. Keep the `/` before the `*`, or the rule also matches `my-service-account-2`.
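
This sketch shows why the `/` matters. The `matches` helper is a hypothetical local model, assuming a trailing `*` means a prefix match and anything else means an exact match. The pod name is also hypothetical.

```python
def matches(subject_prefix: str, sub: str) -> bool:
    """Hypothetical model: a trailing * is a prefix match, anything else is exact."""
    if subject_prefix.endswith("*"):
        return sub.startswith(subject_prefix[:-1])
    return sub == subject_prefix


BASE = "spiffe://prod.example.com/k8s-nodegroup/ns/my-namespace/sa/my-service-account"
mine = BASE + "/pod-abc"  # hypothetical pod name
other = BASE + "-2/pod-abc"  # a different service account

print(matches(BASE + "/*", mine))  # True
print(matches(BASE + "/*", other))  # False
print(matches(BASE + "*", other))  # True: without the /, the rule is too broad
```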

If the name is earlier in the ID, end `subject_prefix` with `*` where the name starts, and add a `condition` that checks the rest of the ID. For how conditions work, see [Rule matching semantics](https://platform.claude.com/docs/en/manage-claude/wif-reference#rule-matching-semantics).
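
This sketch models the two checks for a hypothetical template, `spiffe://<trust-domain>/<node-group>/pod/<pod>/ns/<namespace>/sa/<service-account>`. It uses a Python regular expression to stand in for the `condition`, so it shows the logic and not the real `condition` syntax. The `allowed` helper and pod name are hypothetical.

```python
import re

# Assumption: a hypothetical template with the pod name in the middle of the ID.
PREFIX = "spiffe://prod.example.com/k8s-nodegroup/pod/"  # subject_prefix without the *
# One path segment for the pod name, then the fixed remainder of the ID.
REST = re.compile(r"[^/]+/ns/my-namespace/sa/my-service-account")


def allowed(sub: str) -> bool:
    """Hypothetical model: both the prefix and the stand-in condition must pass."""
    if not sub.startswith(PREFIX):
        return False
    return REST.fullmatch(sub[len(PREFIX):]) is not None


print(allowed(PREFIX + "pod-abc/ns/my-namespace/sa/my-service-account"))  # True
print(allowed(PREFIX + "pod-abc/ns/other-namespace/sa/my-service-account"))  # False
```

Without the second check, the prefix alone would match every pod in the node group.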

### If Anthropic can’t reach your issuer

`discovery` mode needs a public issuer. For other ways to give Anthropic your public keys, see [JWKS source modes](https://platform.claude.com/docs/en/manage-claude/wif-reference#jwks-source-modes).

### If you have more than one trust domain

Register one federation issuer for each trust domain. Each trust domain has its own issuer URL and signing keys.
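
For example, this sketch builds one issuer definition for each trust domain, in the shape used in [Connect your workload](https://platform.claude.com/docs/en/manage-claude/wif-providers/idira-swa#connect-your-workload). The `swa-staging` name and `staging.example.com` trust domain are hypothetical. Use the issuer URL you looked up for each trust domain rather than assuming this pattern.

```python
import json

BASE = "https://acme.secretsmgr.cyberark.cloud/api/swa/trust-domains"

# Assumption: each issuer URL follows this pattern; the staging entry is hypothetical.
issuer_urls = {
    "swa-prod": f"{BASE}/prod.example.com",
    "swa-staging": f"{BASE}/staging.example.com",
}

# One federation issuer per trust domain, each in discovery mode.
issuers = [
    {"name": name, "issuer_url": url, "jwks": {"type": "discovery"}}
    for name, url in issuer_urls.items()
]
print(json.dumps(issuers, indent=2))
```

Each rule then sets `issuer_id` to the issuer for its workload’s trust domain.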

## Next steps

<CardGroup cols={2}>
  <Card title="Use WIF with SPIFFE" icon="fingerprint" href="https://platform.claude.com/docs/en/manage-claude/wif-providers/spiffe">
    Set up WIF with SPIRE or another SPIFFE implementation.
  </Card>

  <Card title="Use WIF with Kubernetes" icon="cube" href="https://platform.claude.com/docs/en/manage-claude/wif-providers/kubernetes">
    Use Kubernetes service account tokens for workloads outside SWA.
  </Card>
</CardGroup>