---
title: Use WIF with Kubernetes
url: https://platform.claude.com/docs/en/manage-claude/wif-providers/kubernetes
description: Authenticate to the Claude API from self-managed Kubernetes clusters using projected service account tokens.
---

Self-managed Kubernetes clusters (kubeadm, k3s, OpenShift, and on-premises distributions) issue signed OIDC JSON Web Tokens (JWTs) to pods through [projected service account tokens](https://kubernetes.io/docs/tasks/configure-pod-container/configure-service-account/#serviceaccount-token-volume-projection). The cluster’s API server acts as the OIDC issuer, and each token’s `sub` claim follows the form `system:serviceaccount:<namespace>:<service-account>`. To find your cluster’s issuer URL, read its discovery document:

```bash
kubectl get --raw /.well-known/openid-configuration | jq -r .issuer
```
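Federation rules match on the `sub` claim, so it can help to build and parse that value in code rather than by hand. The following is a minimal sketch: `service_account_subject` and `parse_subject` are hypothetical helper names, not part of any SDK.

```python
# Hypothetical helpers for the `sub` format; not part of any SDK.
def service_account_subject(namespace: str, name: str) -> str:
    """Build the `sub` value for a Kubernetes service account."""
    return f"system:serviceaccount:{namespace}:{name}"


def parse_subject(sub: str) -> tuple[str, str]:
    """Split a service account `sub` value into (namespace, name)."""
    # Namespace and service account names cannot contain colons,
    # so a valid subject always splits into exactly four parts.
    parts = sub.split(":")
    if len(parts) != 4 or parts[:2] != ["system", "serviceaccount"]:
        raise ValueError(f"not a service account subject: {sub!r}")
    return parts[2], parts[3]


print(service_account_subject("inference", "inference-worker"))
# system:serviceaccount:inference:inference-worker
```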

<Note>
  The mechanism on this page is native to Kubernetes itself: the pod gets a projected service account token, and the cluster API server acts as the OIDC issuer. Every Kubernetes distribution uses it. If you run on a managed Kubernetes service, the cloud provider guides walk through where to find the provider-managed issuer URL: [AWS (EKS)](https://platform.claude.com/docs/en/manage-claude/wif-providers/aws#use-eks-projected-service-account-tokens), [Google Cloud (GKE)](https://platform.claude.com/docs/en/manage-claude/wif-providers/gcp), or [Azure (AKS)](https://platform.claude.com/docs/en/manage-claude/wif-providers/azure#use-entra-workload-identity-on-aks). If your cluster runs SPIRE, the SPIRE OIDC Discovery Provider is the issuer rather than the cluster API server. See [Use WIF with SPIFFE](https://platform.claude.com/docs/en/manage-claude/wif-providers/spiffe). For any other distribution or a managed provider not listed there, follow this guide and use the issuer URL your cluster reports.
</Note>

## Prerequisites

* Familiarity with [Workload Identity Federation (WIF) concepts](https://platform.claude.com/docs/en/manage-claude/workload-identity-federation#concepts): service accounts, federation issuers, and federation rules.

* A Kubernetes cluster with the [`--service-account-issuer`](https://kubernetes.io/docs/reference/command-line-tools-reference/kube-apiserver/) flag configured on the API server. Most distributions set this by default, and kubeadm clusters typically use `https://kubernetes.default.svc.cluster.local`. Your platform team can confirm the value if you don’t have direct access to the API server configuration.

* One of the following so Anthropic can validate token signatures:

  * The issuer’s JWKS endpoint is reachable from the public internet over HTTPS on port 443, or
  * You can fetch the JWKS from inside the cluster and register it in `inline` mode (covered in [Configure Anthropic](https://platform.claude.com/docs/en/manage-claude/wif-providers/kubernetes#configure-anthropic)).

* Permission to create service accounts, federation issuers, and federation rules in the Claude Console for your Anthropic organization.
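If you’re unsure which signature-validation option applies, the URLs in the discovery document offer a first hint. This sketch is a heuristic only: `suggest_jwks_mode`, `looks_public`, the list of internal hostname suffixes, and the sample URLs are assumptions for illustration, and the code inspects the URLs without making any network requests.

```python
import ipaddress
from urllib.parse import urlsplit

# Assumption: hostnames with these suffixes resolve only on internal networks.
INTERNAL_SUFFIXES = (".svc", ".local", ".internal")


def looks_public(url: str) -> bool:
    """Hypothetical check: HTTPS on port 443 with a public-looking DNS hostname."""
    parts = urlsplit(url)
    host = parts.hostname or ""
    if parts.scheme != "https" or (parts.port or 443) != 443:
        return False
    try:
        # IP literal: Anthropic does not accept IP literals in URLs it fetches.
        ipaddress.ip_address(host)
        return False
    except ValueError:
        # DNS name: reject bare hostnames and internal suffixes.
        return "." in host and not host.endswith(INTERNAL_SUFFIXES)


def suggest_jwks_mode(discovery: dict) -> str:
    """Hypothetical helper: guess a JWKS source from a discovery document."""
    urls = (discovery["issuer"], discovery["jwks_uri"])
    return "discovery" if all(looks_public(url) for url in urls) else "inline"


# Sample discovery fields with placeholder values.
print(suggest_jwks_mode({
    "issuer": "https://kubernetes.default.svc.cluster.local",
    "jwks_uri": "https://10.0.0.1:6443/openid/v1/jwks",
}))  # inline
```

A `discovery` result only means that the URLs look public. Confirm that they respond from outside your network before you rely on them.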

## Configure Kubernetes

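Project a service account token into your pod with the audience and lifetime that your federation rule expects. With a `serviceAccountToken` projection, the kubelet writes a JWT to the mount path and replaces it with a fresh one before `expirationSeconds` elapses. This pod spec assumes that a Kubernetes service account named `inference-worker` already exists in the `inference` namespace.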

```yaml Pod
apiVersion: v1
kind: Pod
metadata:
  name: inference-worker
  namespace: inference
spec:
  serviceAccountName: inference-worker
  volumes:
    - name: anthropic-token
      projected:
        sources:
          - serviceAccountToken:
              audience: https://api.anthropic.com
              expirationSeconds: 600
              path: token
  containers:
    - name: app
      image: your-registry/inference-worker:latest
      env:
        - name: ANTHROPIC_IDENTITY_TOKEN_FILE
          value: /var/run/secrets/anthropic.com/token
        - name: ANTHROPIC_FEDERATION_RULE_ID
          value: fdrl_...
        - name: ANTHROPIC_ORGANIZATION_ID
          value: 00000000-0000-0000-0000-000000000000
        - name: ANTHROPIC_SERVICE_ACCOUNT_ID
          value: svac_...
        - name: ANTHROPIC_WORKSPACE_ID  # required when the rule covers multiple workspaces
          value: wrkspc_...
      volumeMounts:
        - name: anthropic-token
          mountPath: /var/run/secrets/anthropic.com
          readOnly: true
```

The token issued for this pod carries `sub: "system:serviceaccount:inference:inference-worker"` and `aud: ["https://api.anthropic.com"]`.
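To confirm those claims, you can decode the token’s payload from inside the pod. This is a minimal sketch for inspection only: `decode_claims` and `read_projected_claims` are hypothetical helpers, and they do not verify the signature.

```python
import base64
import json
from pathlib import Path


def decode_claims(jwt: str) -> dict:
    """Hypothetical helper: return a JWT's payload without verifying it."""
    payload = jwt.strip().split(".")[1]
    # JWT segments are base64url without padding, so restore the padding first.
    payload += "=" * (-len(payload) % 4)
    return json.loads(base64.urlsafe_b64decode(payload))


def read_projected_claims(path: str) -> dict:
    """Hypothetical helper: decode the token file at `path`."""
    return decode_claims(Path(path).read_text())
```

Inside the pod, call `read_projected_claims("/var/run/secrets/anthropic.com/token")` and compare the `iss`, `sub`, and `aud` values with what you expect. Print individual claims rather than the raw token, because the token is a credential.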

## Configure Anthropic

In the Claude Console, go to the [Workload identity](https://platform.claude.com/keys/workload-identity) page (`platform.claude.com/keys/workload-identity`), click **Connect workload**, and select the **Kubernetes** tile. The wizard walks you through registering the issuer, creating a service account, and creating a federation rule.

Use the following values whether you enter them in the wizard or send them to the [Admin API](https://platform.claude.com/docs/en/manage-claude/wif-admin-api):

**Federation issuer:** Many self-managed clusters use an issuer URL such as `https://kubernetes.default.svc.cluster.local` that is not reachable from the public internet. If that applies to your cluster, choose the **inline** JWKS source and paste the cluster’s keys. Fetch them from inside the cluster:

```bash
kubectl get --raw /openid/v1/jwks
```

Then configure the issuer with the contents of the returned `keys` array (not the surrounding `{"keys": [...]}` wrapper):

```json
{
  "name": "onprem-k8s",
  "issuer_url": "https://kubernetes.default.svc.cluster.local",
  "jwks": {
    "type": "inline",
    "keys": [{ "kty": "RSA", "kid": "...", "n": "...", "e": "AQAB" }]
  }
}
```

In `inline` mode, Anthropic only compares the `issuer_url` against the JWT’s `iss` claim and never attempts to reach it. If your issuer is publicly reachable, use `"jwks": {"type": "discovery"}` instead.
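If you script issuer registration, the step to get right is unwrapping the `keys` array from the `kubectl` output. A minimal sketch, assuming the issuer body shape on this page; `inline_issuer` is a hypothetical helper, and the sample key values are placeholders.

```python
import json


def inline_issuer(name: str, issuer_url: str, jwks_json: str) -> dict:
    """Hypothetical helper: build an inline-JWKS issuer body."""
    # Keep only the array and drop the surrounding {"keys": [...]} wrapper.
    keys = json.loads(jwks_json)["keys"]
    return {
        "name": name,
        "issuer_url": issuer_url,
        "jwks": {"type": "inline", "keys": keys},
    }


# Placeholder for the output of `kubectl get --raw /openid/v1/jwks`.
sample_jwks = '{"keys": [{"kty": "RSA", "kid": "key-1", "n": "...", "e": "AQAB"}]}'
issuer = inline_issuer(
    "onprem-k8s", "https://kubernetes.default.svc.cluster.local", sample_jwks
)
print(json.dumps(issuer, indent=2))
```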

<Warning>
  With `inline` keys, you are responsible for updating the issuer when the cluster rotates its service account signing key. Rotation is rare (typically only during cluster upgrades), but after a rotation, token exchanges fail with a signature error until you register the new JWKS.
</Warning>
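One way to catch a rotation early is a periodic job that compares the key IDs the cluster publishes with the ones you registered. This sketch assumes that each key has a unique `kid` that changes on rotation; `unregistered_kids` and the sample key IDs are hypothetical.

```python
def unregistered_kids(cluster_jwks: dict, registered_keys: list[dict]) -> set[str]:
    """Hypothetical helper: key IDs the cluster publishes but the issuer lacks."""
    # Assumption: a rotated signing key is published under a new `kid`.
    registered = {key["kid"] for key in registered_keys}
    published = {key["kid"] for key in cluster_jwks["keys"]}
    return published - registered


# Placeholder data: the cluster now publishes a second key.
cluster_jwks = {"keys": [{"kid": "key-1"}, {"kid": "key-2"}]}
registered_keys = [{"kid": "key-1"}]
print(sorted(unregistered_kids(cluster_jwks, registered_keys)))  # ['key-2']
```

A non-empty result suggests that the issuer’s `keys` array needs an update.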

**Federation rule:** Match the service account’s `sub` claim and the audience you set on the projected token.

```json
{
  "name": "onprem-inference",
  "issuer_id": "fdis_...",
  "match": {
    "subject_prefix": "system:serviceaccount:inference:inference-worker",
    "audience": "https://api.anthropic.com"
  },
  "target": {
    "type": "service_account",
    "service_account_id": "svac_..."
  },
  "workspace_id": "wrkspc_...",
  "oauth_scope": "workspace:developer",
  "token_lifetime_seconds": 3600
}
```

Make the match as specific as the workload allows. Loosen `subject_prefix` to `system:serviceaccount:inference:*` (the trailing `*` makes it a prefix match) only if every service account in the namespace should map to the same Anthropic service account. After you create the rule, set your pod’s `ANTHROPIC_FEDERATION_RULE_ID` environment variable to the rule’s `fdrl_...` ID.
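To reason about which tokens a rule accepts, you can model the `match` block locally. This sketch is an approximation, not Anthropic’s implementation: it assumes that a `subject_prefix` without a trailing `*` must equal `sub` exactly and that `audience` must appear in `aud`. The names `rule_matches` and `batch-job` are hypothetical.

```python
def rule_matches(match: dict, claims: dict) -> bool:
    """Hypothetical local model of a federation rule's `match` block."""
    pattern = match["subject_prefix"]
    if pattern.endswith("*"):
        # Trailing `*`: prefix match on everything before it.
        subject_ok = claims["sub"].startswith(pattern[:-1])
    else:
        # Assumption: no trailing `*` means an exact match.
        subject_ok = claims["sub"] == pattern

    # A JWT `aud` claim can be a single string or a list of strings.
    aud = claims.get("aud", [])
    audiences = [aud] if isinstance(aud, str) else aud
    audience_ok = "audience" not in match or match["audience"] in audiences
    return subject_ok and audience_ok


AUDIENCE = "https://api.anthropic.com"
pinned = {
    "subject_prefix": "system:serviceaccount:inference:inference-worker",
    "audience": AUDIENCE,
}
namespace_wide = {
    "subject_prefix": "system:serviceaccount:inference:*",
    "audience": AUDIENCE,
}

# Hypothetical second service account in the same namespace.
other = {"sub": "system:serviceaccount:inference:batch-job", "aud": [AUDIENCE]}
print(rule_matches(pinned, other))          # False
print(rule_matches(namespace_wide, other))  # True
```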

## Acquire and use the token

The pod spec in [Configure Kubernetes](https://platform.claude.com/docs/en/manage-claude/wif-providers/kubernetes#configure-kubernetes) sets `ANTHROPIC_IDENTITY_TOKEN_FILE` to the path of the projected token file. It also sets `ANTHROPIC_FEDERATION_RULE_ID`, `ANTHROPIC_ORGANIZATION_ID`, `ANTHROPIC_SERVICE_ACCOUNT_ID`, and `ANTHROPIC_WORKSPACE_ID`. With those variables in place, the SDK reads the token from disk on every exchange and refreshes the Anthropic access token automatically.

<CodeGroup>
  ```bash cURL
  JWT=$(cat "$ANTHROPIC_IDENTITY_TOKEN_FILE")

  ACCESS_TOKEN=$(curl -sS https://api.anthropic.com/v1/oauth/token \
    -H "content-type: application/json" \
    -d @- <<JSON | jq -r .access_token
  {
    "grant_type": "urn:ietf:params:oauth:grant-type:jwt-bearer",
    "assertion": "$JWT",
    "federation_rule_id": "$ANTHROPIC_FEDERATION_RULE_ID",
    "organization_id": "$ANTHROPIC_ORGANIZATION_ID",
    "service_account_id": "$ANTHROPIC_SERVICE_ACCOUNT_ID",
    "workspace_id": "$ANTHROPIC_WORKSPACE_ID"
  }
  JSON
  )

  curl https://api.anthropic.com/v1/messages \
    -H "authorization: Bearer $ACCESS_TOKEN" \
    -H "anthropic-version: 2026-10-21" \
    -H "content-type: application/json" \
    -d '{
      "model": "claude-opus-5-6",
      "max_tokens": 1024,
      "messages": [{"role": "user", "content": "Hello, Claude"}]
    }'
  ```

  ```bash CLI
  # Reads ANTHROPIC_FEDERATION_RULE_ID, ANTHROPIC_ORGANIZATION_ID,
  # ANTHROPIC_SERVICE_ACCOUNT_ID, and ANTHROPIC_IDENTITY_TOKEN_FILE.
  # For a rule enabled for all workspaces or more than one, set ANTHROPIC_PROFILE
  # to a federation profile that sets workspace_id.
  ant messages create \
    --model claude-opus-5-6 \
    --max-tokens 1024 \
    --message '{role: user, content: "Hello, Claude"}'
  ```

  ```python Python
  import anthropic

  # Reads ANTHROPIC_IDENTITY_TOKEN_FILE, ANTHROPIC_FEDERATION_RULE_ID,
  # ANTHROPIC_ORGANIZATION_ID, ANTHROPIC_SERVICE_ACCOUNT_ID, and ANTHROPIC_WORKSPACE_ID
  # from the pod's environment.
  client = anthropic.Anthropic()

  message = client.messages.create(
      model="claude-opus-5-6",
      max_tokens=1024,
      messages=[{"role": "user", "content": "Hello, Claude"}],
  )
  print(next(block.text for block in message.content if block.type == "text"))
  ```

  ```typescript TypeScript
  import Anthropic from "@anthropic-ai/sdk";

  // Reads ANTHROPIC_IDENTITY_TOKEN_FILE, ANTHROPIC_FEDERATION_RULE_ID,
  // ANTHROPIC_ORGANIZATION_ID, ANTHROPIC_SERVICE_ACCOUNT_ID, and ANTHROPIC_WORKSPACE_ID
  // from the pod's environment.
  const client = new Anthropic();

  const message = await client.messages.create({
    model: "claude-opus-5-6",
    max_tokens: 1024,
    messages: [{ role: "user", content: "Hello, Claude" }]
  });
  for (const block of message.content) {
    if (block.type === "text") {
      console.log(block.text);
    }
  }
  ```

  ```csharp C#
  using Anthropic;
  using Anthropic.Models.Messages;

  // Reads ANTHROPIC_IDENTITY_TOKEN_FILE, ANTHROPIC_FEDERATION_RULE_ID,
  // ANTHROPIC_ORGANIZATION_ID, ANTHROPIC_SERVICE_ACCOUNT_ID, and ANTHROPIC_WORKSPACE_ID
  // from the pod's environment.
  using var client = new AnthropicClient();

  var message = await client.Messages.Create(new()
  {
      Model = Model.ClaudeOpus5_6,
      MaxTokens = 1024,
      Messages = [new UserMessageParam { Content = "Hello, Claude" }],
  });
  foreach (var block in message.Content)
  {
      if (block.Value is TextBlock textBlock)
      {
          Console.WriteLine(textBlock.Text);
      }
  }
  ```

  ```go Go
  package main

  import (
  	"context"
  	"fmt"

  	"github.com/anthropics/anthropic-sdk-go/v2"
  )

  func main() {
  	// Reads ANTHROPIC_IDENTITY_TOKEN_FILE, ANTHROPIC_FEDERATION_RULE_ID,
  	// ANTHROPIC_ORGANIZATION_ID, ANTHROPIC_SERVICE_ACCOUNT_ID, and ANTHROPIC_WORKSPACE_ID
  	// from the pod's environment.
  	client := anthropic.NewClient()

  	message, err := client.Messages.New(context.TODO(), anthropic.MessageNewParams{
  		Model:     anthropic.ModelClaudeOpus5_6,
  		MaxTokens: 1024,
  		Messages: []anthropic.MessageParam{
  			anthropic.NewUserMessage(anthropic.NewTextBlock("Hello, Claude")),
  		},
  	})
  	if err != nil {
  		panic(err)
  	}
  	// Print the first text block in the response.
  	for _, block := range message.Content {
  		if textBlock, ok := block.AsAny().(anthropic.TextBlock); ok {
  			fmt.Println(textBlock.Text)
  			break
  		}
  	}
  }
  ```

  ```java Java
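  import com.anthropic.client.AnthropicClient;
  import com.anthropic.client.okhttp.AnthropicOkHttpClient;
  import com.anthropic.models.messages.MessageCreateParams;
  import com.anthropic.models.messages.Model;

  void main() {
      // Reads the ANTHROPIC_* federation variables from the pod's environment.
      AnthropicClient client = AnthropicOkHttpClient.fromEnv();

      var message = client.messages().create(MessageCreateParams.builder()
          .model(Model.CLAUDE_OPUS_5_6)
          .maxTokens(1024)
          .addUserMessage("Hello, Claude")
          .build());

      IO.println(message.content());
  }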
  ```

  ```php PHP
  <?php

  require __DIR__ . '/vendor/autoload.php';

  use Anthropic\Client;

  // Reads ANTHROPIC_FEDERATION_RULE_ID, ANTHROPIC_ORGANIZATION_ID,
  // ANTHROPIC_SERVICE_ACCOUNT_ID, ANTHROPIC_WORKSPACE_ID, and ANTHROPIC_IDENTITY_TOKEN_FILE
  $client = new Client();

  $message = $client->messages->create(
      model: 'claude-opus-5-6',
      maxTokens: 1024,
      messages: [['role' => 'user', 'content' => 'Hello, Claude']],
  );
  $textBlock = array_find($message->content, static fn ($block): bool => $block->type === 'text');
  echo $textBlock->text, PHP_EOL;
  ```

  ```ruby Ruby
  require "anthropic"

  # Reads ANTHROPIC_FEDERATION_RULE_ID, ANTHROPIC_ORGANIZATION_ID,
  # ANTHROPIC_SERVICE_ACCOUNT_ID, ANTHROPIC_WORKSPACE_ID, and ANTHROPIC_IDENTITY_TOKEN_FILE
  client = Anthropic::Client.new

  message = client.messages.create(
    model: "claude-opus-5-6",
    max_tokens: 1024,
    messages: [{role: "user", content: "Hello, Claude"}]
  )
  puts message.content.find { it.type == :text }.text
  ```

  ```rust Rust
  // Reads ANTHROPIC_IDENTITY_TOKEN_FILE, ANTHROPIC_FEDERATION_RULE_ID,
  // ANTHROPIC_ORGANIZATION_ID, ANTHROPIC_SERVICE_ACCOUNT_ID, and ANTHROPIC_WORKSPACE_ID
  // from the pod's environment.
  let client = Client::from_env()?;

  let question = MessageParam::user("Hello, Claude");
  let params = MessageCreateParams::builder()
      .model(Model::ClaudeOpus5_6)
      .max_tokens(1024)
      .messages([question])
      .build();
  let message = client.messages().create(params).await?;
  println!("{}", message.text());
  ```
</CodeGroup>
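If you call the API without an SDK, your code has to handle the refresh itself. The following sketch reuses the endpoint and request fields from the cURL example. It illustrates the pattern and is not how the SDKs are implemented: `read_jwt`, `exchange`, `AccessTokenCache`, and the 60-second refresh margin are assumptions.

```python
import json
import os
import time
import urllib.request
from pathlib import Path

TOKEN_URL = "https://api.anthropic.com/v1/oauth/token"


def read_jwt() -> str:
    """Hypothetical helper: read the current projected token from disk."""
    return Path(os.environ["ANTHROPIC_IDENTITY_TOKEN_FILE"]).read_text().strip()


def exchange(jwt: str) -> dict:
    """Hypothetical helper: trade the projected JWT for an access token."""
    body = {
        "grant_type": "urn:ietf:params:oauth:grant-type:jwt-bearer",
        "assertion": jwt,
        "federation_rule_id": os.environ["ANTHROPIC_FEDERATION_RULE_ID"],
        "organization_id": os.environ["ANTHROPIC_ORGANIZATION_ID"],
        "service_account_id": os.environ["ANTHROPIC_SERVICE_ACCOUNT_ID"],
        "workspace_id": os.environ["ANTHROPIC_WORKSPACE_ID"],
    }
    request = urllib.request.Request(
        TOKEN_URL,
        data=json.dumps(body).encode(),  # Supplying data makes this a POST.
        headers={"content-type": "application/json"},
    )
    with urllib.request.urlopen(request, timeout=10) as response:
        return json.load(response)


class AccessTokenCache:
    """Hypothetical cache that exchanges again shortly before expiry."""

    # Assumption: refreshing 60 seconds early leaves enough headroom.
    def __init__(self, read=read_jwt, swap=exchange, clock=time.monotonic, margin=60):
        self._read = read
        self._swap = swap
        self._clock = clock
        self._margin = margin
        self._token = None
        self._refresh_at = 0.0

    def get(self) -> str:
        if self._token is None or self._clock() >= self._refresh_at:
            # Read the JWT on every exchange to pick up the rotated file.
            response = self._swap(self._read())
            self._token = response["access_token"]
            self._refresh_at = self._clock() + response["expires_in"] - self._margin
        return self._token
```

Create one `AccessTokenCache()` per process and send the result of `get()` as the `Bearer` token on each request. Caching the access token but not the JWT matters because the projected file changes as the token rotates. This sketch omits locking and retries.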

## Verify the setup

A successful exchange returns an `access_token` starting with `sk-ant-oat01-` and an `expires_in` value in seconds. If the exchange fails with the opaque `401` `authentication_error` response (message `Authentication failed`), check the [authentication history page](https://platform.claude.com/keys/workload-identity?tab=history) in the Claude Console for the deny reason. Then see [Troubleshoot a failed exchange](https://platform.claude.com/docs/en/manage-claude/wif-reference#troubleshoot-a-failed-exchange). The most common Kubernetes-side cause is a JWKS key mismatch. In `inline` mode, refetch the keys with `kubectl get --raw /openid/v1/jwks` and update the issuer.
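Because the `401` response doesn’t name a cause, a local comparison of the token against your configuration can narrow it down. This sketch assumes an `inline` issuer body like the one on this page. The helpers `local_problems` and `decode_segment` are hypothetical, they cover only four common mismatches, and they do not verify the signature.

```python
import base64
import json
import time


def decode_segment(segment: str) -> dict:
    """Hypothetical helper: decode one unpadded base64url JWT segment."""
    segment += "=" * (-len(segment) % 4)
    return json.loads(base64.urlsafe_b64decode(segment))


def local_problems(jwt: str, issuer: dict, audience: str) -> list[str]:
    """Hypothetical helper: list mismatches with an inline issuer and audience."""
    header_segment, payload_segment, _signature = jwt.strip().split(".")
    header = decode_segment(header_segment)
    claims = decode_segment(payload_segment)

    problems = []
    # The header's `kid` names the key that signed the token.
    if header.get("kid") not in {key["kid"] for key in issuer["jwks"]["keys"]}:
        problems.append("kid is not in the registered keys")
    if claims.get("iss") != issuer["issuer_url"]:
        problems.append("iss differs from issuer_url")
    aud = claims.get("aud", [])
    if audience not in ([aud] if isinstance(aud, str) else aud):
        problems.append("aud lacks the rule's audience")
    # `exp` is expressed in seconds since the Unix epoch.
    if claims.get("exp", 0) <= time.time():
        problems.append("token has expired")
    return problems
```

An empty list doesn’t guarantee a successful exchange, so treat the deny reason in the Claude Console as the source of truth.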

## Scope your rule

<Warning>
  A `subject_prefix` of `system:serviceaccount:*` matches every service account in the cluster, so any pod can obtain a federated Anthropic token. Without an `audience` matcher, the rule also matches the cluster’s default-audience tokens, which every pod already has projected.
</Warning>

Lock the rule’s `match` block to the narrowest scope that fits your use case:

* **Pin namespace and service-account name:** Use the full `system:serviceaccount:<namespace>:<name>` value with no trailing `*`.
* **Always set an audience:** Require `audience` on the rule and set the same value on the pod’s `serviceAccountToken` projection so Anthropic rejects default-audience tokens.
* **Use a separate rule for each namespace:** Create a distinct rule and Anthropic service account for each namespace rather than widening one rule.
* **Scope inline-JWKS issuers to one cluster:** When several clusters share an issuer URL, register each cluster’s JWKS as its own federation issuer and bind rules to that issuer only.
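If you keep rule definitions in version control, a small check can flag broad `match` blocks during review. A minimal sketch that covers the subject and audience guidelines only; `scope_warnings` and its messages are hypothetical.

```python
def scope_warnings(match: dict) -> list[str]:
    """Hypothetical lint for a federation rule's `match` block."""
    warnings = []
    subject = match.get("subject_prefix", "")
    if subject.endswith("*"):
        # "system:serviceaccount:<namespace>:" has three colons, so fewer
        # than three means the wildcard starts before the namespace ends.
        if subject.count(":") < 3:
            warnings.append("wildcard can span namespaces")
        else:
            warnings.append("wildcard can match several service accounts")
    if not match.get("audience"):
        warnings.append("no audience: default-audience tokens can match")
    return warnings


print(scope_warnings({"subject_prefix": "system:serviceaccount:*"}))
# ['wildcard can span namespaces', 'no audience: default-audience tokens can match']
```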

## Next steps

* [Workload Identity Federation](https://platform.claude.com/docs/en/manage-claude/workload-identity-federation): concepts, the token-exchange flow, and SDK configuration options.
* [WIF reference](https://platform.claude.com/docs/en/manage-claude/wif-reference): environment variables, JWKS source modes, and rule match modes.