---
title: Use WIF with Microsoft Entra ID
url: https://platform.claude.com/docs/en/manage-claude/wif-providers/azure
description: Authenticate Azure workloads to the Claude API with a managed identity or Entra Workload Identity.
---

Azure workloads authenticate to the Claude API by presenting a JSON Web Token (JWT) issued by Microsoft Entra ID, then exchanging it for a short-lived Anthropic access token. The setup follows the same shape on every Azure platform:

1. **Register the token audience:** Create one app registration in your Microsoft Entra tenant to represent the Claude API audience. Every workload in the tenant requests Entra tokens for it.
2. **Set up the identity for your platform:** Use a managed identity on VMs, VM Scale Sets, App Service, Functions, and Container Apps, or Entra Workload Identity on Azure Kubernetes Service (AKS).
3. **Configure Anthropic:** Register your tenant’s Entra issuer, create a service account, and write a federation rule that matches the token’s claims.
4. **Exchange at runtime:** Your workload exchanges its Entra-issued token at `POST /v1/oauth/token` for an `sk-ant-oat01-...` Anthropic access token and calls Claude with it.

On both paths, the token you present to Anthropic carries your tenant-specific Entra issuer in the `iss` claim and the managed identity’s object ID in the `sub` and `oid` claims. Only the way the workload obtains that token differs. For VMs, VM Scale Sets, App Service, Functions, and Container Apps, see [Use a managed identity](https://platform.claude.com/docs/en/manage-claude/wif-providers/azure#use-a-managed-identity). For AKS, see [Use Entra Workload Identity on AKS](https://platform.claude.com/docs/en/manage-claude/wif-providers/azure#use-entra-workload-identity-on-aks).

## Prerequisites

* Familiarity with [Workload Identity Federation (WIF) concepts](https://platform.claude.com/docs/en/manage-claude/workload-identity-federation#concepts): service accounts, federation issuers, and federation rules.
* An Azure subscription with permission to assign managed identities (or configure Entra Workload Identity on AKS).
* Permission to create one app registration and service principal in your Microsoft Entra tenant (the shared Claude API audience). Entra only issues tokens for an audience that exists in the tenant, so the [Register the token audience](https://platform.claude.com/docs/en/manage-claude/wif-providers/azure#register-the-token-audience) step is required before any token request succeeds.
* Your Microsoft Entra tenant ID. Find it in the Azure portal under **Microsoft Entra ID → Overview → Tenant ID**.
* Permission to create service accounts, federation issuers, and federation rules in the Claude Console for your Anthropic organization.

## Register the token audience

Microsoft Entra ID only issues a token when the requested audience exists in your tenant as an app registration with a service principal. Create one app registration to represent the Claude API audience. Every workload in the tenant can request tokens for it. Without this registration, token requests fail with a “resource not found in tenant” error (`AADSTS50001` from the managed identity endpoints, `AADSTS500011` from the Entra token endpoint).

```bash
# Create the app registration that represents the Claude API audience.
APP_ID=$(az ad app create --display-name claude-api-federation --query appId -o tsv)

# Request v2.0 access tokens and set the api://<APP_ID> identifier URI.
az ad app update --id "$APP_ID" \
  --identifier-uris "api://$APP_ID" \
  --set api.requestedAccessTokenVersion=2

# Create the service principal so the audience resolves in your tenant.
az ad sp create --id "$APP_ID"
```

<Note>
  Use the `api://<APP_ID>` identifier URI format. Entra restricts `https://` identifier URIs to your tenant’s verified domains, so most tenants cannot register a URI such as `https://api.anthropic.com`. Entra accepts `api://<APP_ID>` in every tenant. With `requestedAccessTokenVersion: 2`, tokens for this audience are v2.0, which is what this guide assumes. If you reuse an existing registration that emits v1.0 tokens, see [If your tokens are v1.0](https://platform.claude.com/docs/en/manage-claude/wif-providers/azure#if-your-tokens-are-v1-0).
</Note>
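
The same `<APP_ID>` appears in three forms across this guide, and they are easy to mix up. The following minimal sketch lists them side by side, assuming v2.0 tokens. The `audience_values` helper and the sample GUID are hypothetical.

```python
def audience_values(app_id: str) -> dict[str, str]:
    """Hypothetical helper: the forms of the audience app ID used in this guide."""
    identifier_uri = f"api://{app_id}"
    return {
        # The "resource" parameter sent to the managed identity token endpoints.
        "resource": identifier_uri,
        # The scope passed to the Azure Identity client library.
        "scope": f"{identifier_uri}/.default",
        # The "aud" claim of a v2.0 token (assumed here): the bare client ID.
        "aud": app_id,
    }


# Hypothetical GUID, for illustration only.
values = audience_values("11111111-2222-3333-4444-555555555555")
for name, value in values.items():
    print(f"{name}: {value}")
```

You request the token with the `api://` form, but the federation rule’s `audience` field takes the bare GUID.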

## Use a managed identity

Use this path when your workload runs on a VM, a VM Scale Set, App Service, Functions, or Container Apps. The workload requests an Entra-issued JWT for its assigned managed identity from the platform’s local token endpoint, then exchanges that JWT with Anthropic.

### Configure the managed identity

<Steps>
  <Step title="Attach a managed identity">
    Enable a system-assigned or user-assigned managed identity on your Azure resource. In the Azure portal, open the resource, go to **Identity**, and turn on **System assigned** (or attach a user-assigned identity).

    After you attach the identity, note its **Object (principal) ID**. This GUID appears as both the `sub` and `oid` claims in the issued token, and your Anthropic federation rule matches on it. For a system-assigned identity, find it on the resource’s **Identity** page. For a user-assigned identity, find it on the managed identity resource’s **Overview** page. (A managed identity has only a service principal in Microsoft Entra ID, not an app registration.)
  </Step>

  <Step title="Find the platform’s token endpoint">
    The platform exposes a local token endpoint once you attach the identity:

    * **VMs and VM Scale Sets:** Azure Instance Metadata Service (IMDS) at `http://169.254.169.254/metadata/identity/oauth2/token` with the header `Metadata: true` and `api-version=2018-02-01`.
    * **App Service, Functions, and Container Apps:** The URL in the `IDENTITY_ENDPOINT` environment variable with the header `X-IDENTITY-HEADER` set to the value of `IDENTITY_HEADER`, and `api-version=2019-08-01`. IMDS is not reachable on these platforms.

    If the resource has more than one user-assigned managed identity, add `client_id=<IDENTITY_CLIENT_ID>` to the token request to select one. Azure recommends always specifying it. Without it, the outcome depends on whether the resource also has a system-assigned identity enabled. If it does, the request silently falls back to that identity and then fails your federation rule’s `oid` match. If it does not, the request fails outright as soon as you attach a second user-assigned identity.
  </Step>

  <Step title="Decode a sample token">
    Request a token from the endpoint and decode its payload to confirm the claims your federation rule needs to match. (For the decode command, see [Troubleshoot a failed exchange](https://platform.claude.com/docs/en/manage-claude/wif-reference#troubleshoot-a-failed-exchange).) A v2.0 token for a managed identity carries these claims:

    ```json
    {
      "iss": "https://login.microsoftonline.com/<TENANT_ID>/v2.0",
      "sub": "9f8e7d6c-1a2b-3c4d-5e6f-...",
      "aud": "<APP_ID>",
      "oid": "9f8e7d6c-1a2b-3c4d-5e6f-...",
      "tid": "<TENANT_ID>",
      "azp": "<IDENTITY_CLIENT_ID>",
      "ver": "2.0",
      "exp": 1775527120
    }
    ```

    | Claim | Value | Match this when |
    | ----- | ----- | ----- |
    | `oid` | The managed identity’s object ID, identical to `sub` | You want to authorize one specific managed identity. This is the default. The rule in [Configure Anthropic](https://platform.claude.com/docs/en/manage-claude/wif-providers/azure#configure-anthropic) matches it. |
    | `azp` | The calling identity’s client ID | You want to authorize every workload that shares one app registration. For a managed identity, `azp` is unique to that identity, so it is equivalent to `oid`. |
    | `aud` | The audience app registration’s client ID (the `<APP_ID>` GUID from [Register the token audience](https://platform.claude.com/docs/en/manage-claude/wif-providers/azure#register-the-token-audience)) | Always. The rule’s `audience` field must equal the token’s `aud` value exactly. |
    | `tid` | Your tenant ID | You want defense in depth. The issuer URL already pins the tenant. |

    If the decoded token’s `ver` claim is `1.0`, the claim names and values differ. See [If your tokens are v1.0](https://platform.claude.com/docs/en/manage-claude/wif-providers/azure#if-your-tokens-are-v1-0) before continuing.
  </Step>
</Steps>
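
To script the claim check from the last step, you can decode the payload locally and compare it with the values you expect. The following minimal sketch assumes a v2.0 token. It does not verify the signature, so use it only to inspect a token. The helper names and sample values are hypothetical.

```python
import base64
import json


def decode_payload(token: str) -> dict:
    """Hypothetical helper: decode a JWT payload without verifying the signature."""
    payload = token.split(".")[1]
    # JWT segments are base64url without padding, so restore the padding first.
    padded = payload + "=" * (-len(payload) % 4)
    return json.loads(base64.urlsafe_b64decode(padded))


def claim_mismatches(claims: dict, tenant_id: str, app_id: str, object_id: str) -> list[str]:
    """Hypothetical helper: name each claim that differs from the expected v2.0 value."""
    expected = {
        "ver": "2.0",
        "iss": f"https://login.microsoftonline.com/{tenant_id}/v2.0",
        "aud": app_id,
        "tid": tenant_id,
        "oid": object_id,
        "sub": object_id,
    }
    return [name for name, value in expected.items() if claims.get(name) != value]


# Hypothetical unsigned token standing in for the one your endpoint returns.
sample_claims = {
    "ver": "2.0",
    "iss": "https://login.microsoftonline.com/my-tenant/v2.0",
    "aud": "my-app",
    "tid": "my-tenant",
    "oid": "my-identity",
    "sub": "my-identity",
}
encoded = base64.urlsafe_b64encode(json.dumps(sample_claims).encode()).decode().rstrip("=")
sample_token = f"header.{encoded}.signature"

print(claim_mismatches(decode_payload(sample_token), "my-tenant", "my-app", "my-identity"))
```

An empty list means every checked claim has the expected value. A mismatch on `oid` and `sub` can indicate that the request fell back to a different identity.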

### Configure Anthropic

In the Claude Console, go to the [Workload identity](https://platform.claude.com/keys/workload-identity) page, click **Connect workload**, and select the **Microsoft Entra** tile. The wizard walks you through registering the issuer, creating a service account, and creating a federation rule.

Use the following values whether you enter them in the wizard or send them to the [Admin API](https://platform.claude.com/docs/en/manage-claude/wif-admin-api):

**Federation issuer:** Select **v2.0 (login.microsoftonline.com)** in the wizard’s **Token issuer** selector. (The selector defaults to v1. That default serves tenants whose existing registrations emit v1.0 tokens.) Entra publishes an OpenID Connect (OIDC) discovery document at the tenant-specific issuer URL, so use discovery mode. Each Microsoft Entra tenant you federate needs its own issuer record.

```json
{
  "name": "azure-prod-tenant",
  "issuer_url": "https://login.microsoftonline.com/<TENANT_ID>/v2.0",
  "jwks": { "type": "discovery" },
  "max_jwt_lifetime_seconds": 86400
}
```
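
Discovery mode depends on that document being reachable, so you can confirm the issuer URL before you register it. The following minimal sketch uses the standard OIDC path `/.well-known/openid-configuration` and assumes the tenant ID is the GUID form. The helper names are hypothetical.

```python
import json
import urllib.request


def issuer_url(tenant_id: str) -> str:
    """Hypothetical helper: the v2.0 issuer URL for a tenant GUID."""
    return f"https://login.microsoftonline.com/{tenant_id}/v2.0"


def discovery_url(issuer: str) -> str:
    """Append the standard OIDC discovery path to the issuer URL."""
    return issuer.rstrip("/") + "/.well-known/openid-configuration"


def fetch_discovery(issuer: str) -> dict:
    """Download and parse the discovery document (requires network access)."""
    with urllib.request.urlopen(discovery_url(issuer), timeout=5) as response:
        return json.load(response)


def jwks_uri(issuer: str, document: dict) -> str:
    """Return the signing key URL after checking that the document names this issuer."""
    if document.get("issuer") != issuer:
        raise ValueError(f"issuer mismatch: {document.get('issuer')!r}")
    return document["jwks_uri"]
```

For example, set `issuer = issuer_url("<TENANT_ID>")` and call `jwks_uri(issuer, fetch_discovery(issuer))`.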

<Warning>
  Managed identity workloads need `max_jwt_lifetime_seconds: 86400`. Azure issues managed identity tokens with up to 24 hours between `iat` and `exp`, caches each resource’s token for that window, and offers no way to force an early refresh. The issuer’s 1-hour default rejects those tokens, so the exchange fails with an opaque `401` `authentication_error` response (message `Authentication failed`).

  The **Connect workload** wizard’s **Microsoft Entra** tile creates the issuer with `max_jwt_lifetime_seconds` set to `7500`, which is also too short, and provides no field to change it during creation. Complete the wizard, then open the **Issuers** tab on the [Workload identity](https://platform.claude.com/keys/workload-identity) page in the Claude Console, edit the issuer, and raise the value to `86400`. You can also update the issuer through the Admin API.
</Warning>
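
Because the `401` response does not name the cause, it can help to compare a decoded token’s lifetime with the issuer’s limit yourself. The following minimal sketch assumes the limit applies to `exp - iat` and is inclusive. The helper name and the sample timestamps are hypothetical.

```python
def exceeds_max_lifetime(claims: dict, max_jwt_lifetime_seconds: int) -> bool:
    """Hypothetical helper. Assumes the limit is an inclusive bound on exp - iat."""
    return claims["exp"] - claims["iat"] > max_jwt_lifetime_seconds


# Hypothetical token with 24 hours (86400 seconds) between iat and exp.
claims = {"iat": 1775440720, "exp": 1775527120}

# The 1-hour default, the wizard's value, and the value this guide sets.
for limit in (3600, 7500, 86400):
    verdict = "too long" if exceeds_max_lifetime(claims, limit) else "within limit"
    print(f"{limit}: {verdict}")
```

Under that assumption, only the `86400` limit admits a 24-hour token.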

A longer accepted lifetime means a leaked Entra token stays exchangeable for longer. If a token leaks, disable the federation rule. A tight `oid` match limits which identities can exchange a token, as described in [Scope your rule](https://platform.claude.com/docs/en/manage-claude/wif-providers/azure#scope-your-rule).

**Federation rule:** Match on the managed identity’s object ID and your tenant ID. For the v2.0 tokens this guide configures, the `audience` value is the audience app registration’s client ID (the `<APP_ID>` GUID from [Register the token audience](https://platform.claude.com/docs/en/manage-claude/wif-providers/azure#register-the-token-audience)). Use the exact `aud` value from your decoded token.

```json
{
  "name": "azure-inference-worker",
  "issuer_id": "fdis_...",
  "match": {
    "audience": "<APP_ID>",
    "claims": {
      "oid": "9f8e7d6c-1a2b-3c4d-5e6f-...",
      "tid": "<TENANT_ID>"
    }
  },
  "target": {
    "type": "service_account",
    "service_account_id": "svac_..."
  },
  "workspace_id": "wrkspc_...",
  "oauth_scope": "workspace:developer",
  "token_lifetime_seconds": 600
}
```

`token_lifetime_seconds` is the lifetime of the Anthropic access token the exchange returns, not of the Entra token. The SDK refreshes the access token for you.
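
To avoid copy errors in the rule’s `match` object, you can build it from a decoded token and test it against other identities. The following minimal sketch models matching as exact string equality on each field, which is an assumption rather than the service’s implementation. The helper names and claim values are hypothetical.

```python
def build_match(claims: dict) -> dict:
    """Hypothetical helper: copy the rule's match values from decoded token claims."""
    return {
        "audience": claims["aud"],
        "claims": {"oid": claims["oid"], "tid": claims["tid"]},
    }


def rule_matches(match: dict, claims: dict) -> bool:
    """Local model of the rule. Assumes exact equality on aud and on every listed claim."""
    if claims.get("aud") != match["audience"]:
        return False
    return all(claims.get(name) == value for name, value in match["claims"].items())


# Hypothetical claims for two identities in the same tenant.
worker = {"aud": "my-app", "oid": "worker-identity", "tid": "my-tenant"}
other = {**worker, "oid": "other-identity"}

match = build_match(worker)
print(rule_matches(match, worker))  # True
print(rule_matches(match, other))  # False
```

Every workload in the tenant can request a token for the same audience, so the `oid` entry is what separates one identity from another.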

### Acquire and use the token

At runtime, your workload fetches its Entra token, exchanges it at `POST /v1/oauth/token`, and uses the returned access token to call Claude. The SDK handles the exchange and refresh loop when you supply the identity token option, as shown in the following examples. That option is `identity_token_provider` in Python and Ruby, `identityTokenProvider` in TypeScript, `identityProvider` in PHP, `IdentityTokenProvider` in C#, `option.WithFederationTokenProvider()` in Go, `IdentityTokenConfig` in Java, and `.identity_token()` in Rust. Where that option takes a token provider, the SDK calls it again for each refresh.

The samples fetch the managed identity token from the platform’s token endpoint. That endpoint is IMDS on VMs and VM Scale Sets, or the `IDENTITY_ENDPOINT` service on App Service, Functions, and Container Apps. Replace `<APP_ID>` in the `api://<APP_ID>` resource value with the audience app registration’s client ID from [Register the token audience](https://platform.claude.com/docs/en/manage-claude/wif-providers/azure#register-the-token-audience).
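
The samples mention `client_id` only in comments. The following minimal sketch shows one way to choose the endpoint and select a user-assigned identity in the same place. It builds the URL and headers without sending the request. The `token_request` helper and the sample values are hypothetical.

```python
import os
from collections.abc import Mapping
from typing import Optional
from urllib.parse import urlencode

IMDS_URL = "http://169.254.169.254/metadata/identity/oauth2/token"


def token_request(
    app_id: str,
    client_id: Optional[str] = None,
    env: Mapping[str, str] = os.environ,
) -> tuple[str, dict[str, str]]:
    """Hypothetical helper: return the URL and headers for a managed identity token."""
    if endpoint := env.get("IDENTITY_ENDPOINT"):
        # App Service, Functions, Container Apps
        api_version = "2019-08-01"
        headers = {"X-IDENTITY-HEADER": env["IDENTITY_HEADER"]}
    else:
        # VM or VM Scale Set: IMDS
        endpoint = IMDS_URL
        api_version = "2018-02-01"
        headers = {"Metadata": "true"}

    params = {"api-version": api_version, "resource": f"api://{app_id}"}
    if client_id:
        # Select one user-assigned identity explicitly.
        params["client_id"] = client_id
    return f"{endpoint}?{urlencode(params)}", headers


# Hypothetical values; an empty environment selects the IMDS branch.
url, headers = token_request("my-app", client_id="my-identity-client", env={})
print(url)
```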

<Tip>
  If your workload already uses the Azure Identity client library, get the Entra token from it (`DefaultAzureCredential` with the scope `api://<APP_ID>/.default`) instead of calling the token endpoints directly. Supply it to `identity_token_provider` (typescript: `identityTokenProvider`; php: `identityProvider`; csharp: `IdentityTokenProvider`; go: `option.WithFederationTokenProvider()`; java: `IdentityTokenConfig`; rust: `.identity_token()`) the way the examples do. The library selects the correct endpoint on every Azure platform, including AKS with Entra Workload Identity.
</Tip>
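
A minimal sketch of that approach in Python follows, assuming the `azure-identity` and `anthropic` packages are installed. The `entra_token_provider` and `build_client` helpers are hypothetical. The credentials arguments mirror the Python example on this page.

```python
import os
from typing import Callable


def entra_token_provider(credential, app_id: str) -> Callable[[], str]:
    """Hypothetical helper: wrap an Azure credential as a zero-argument token provider."""
    scope = f"api://{app_id}/.default"
    # get_token returns an object whose .token attribute holds the JWT.
    return lambda: credential.get_token(scope).token


def build_client(app_id: str):
    """Hypothetical helper. Assumes azure-identity and anthropic are installed."""
    import anthropic
    from anthropic import WorkloadIdentityCredentials
    from azure.identity import DefaultAzureCredential

    return anthropic.Anthropic(
        credentials=WorkloadIdentityCredentials(
            identity_token_provider=entra_token_provider(DefaultAzureCredential(), app_id),
            federation_rule_id=os.environ["ANTHROPIC_FEDERATION_RULE_ID"],
            organization_id=os.environ["ANTHROPIC_ORGANIZATION_ID"],
            service_account_id=os.environ["ANTHROPIC_SERVICE_ACCOUNT_ID"],
            workspace_id=os.environ.get("ANTHROPIC_WORKSPACE_ID"),
        ),
    )
```

Call `build_client("<APP_ID>")` once at startup. To select a user-assigned identity, pass `managed_identity_client_id="<IDENTITY_CLIENT_ID>"` to `DefaultAzureCredential`.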

<CodeGroup>
  ```bash cURL
  # 1. Fetch the Entra-issued token (managed identity).
  #    On a VM or VM Scale Set, use IMDS. With multiple user-assigned
  #    identities, append &client_id=<IDENTITY_CLIENT_ID>.
  ENTRA_TOKEN=$(curl -sS -H "Metadata: true" \
    "http://169.254.169.254/metadata/identity/oauth2/token?api-version=2018-02-01&resource=api://<APP_ID>" \
    | jq -r .access_token)

  #    On App Service, Functions, or Container Apps, use the local token
  #    service instead (IMDS is not reachable there):
  # ENTRA_TOKEN=$(curl -sS -H "X-IDENTITY-HEADER: $IDENTITY_HEADER" \
  #   "$IDENTITY_ENDPOINT?api-version=2019-08-01&resource=api://<APP_ID>" \
  #   | jq -r .access_token)

  #    For AKS with Entra Workload Identity, use the two-hop exchange in the
  #    "Use Entra Workload Identity on AKS" section instead.

  # 2. Exchange it for an Anthropic access token.
  RESPONSE=$(curl -sS https://api.anthropic.com/v1/oauth/token \
    -H "content-type: application/json" \
    -d @- <<JSON
  {
    "grant_type": "urn:ietf:params:oauth:grant-type:jwt-bearer",
    "assertion": "$ENTRA_TOKEN",
    "federation_rule_id": "$ANTHROPIC_FEDERATION_RULE_ID",
    "organization_id": "$ANTHROPIC_ORGANIZATION_ID",
    "service_account_id": "$ANTHROPIC_SERVICE_ACCOUNT_ID",
    "workspace_id": "$ANTHROPIC_WORKSPACE_ID"
  }
  JSON
  )

  ACCESS_TOKEN=$(jq -r .access_token <<<"$RESPONSE")

  # 3. Call the Claude API with the access token.
  curl https://api.anthropic.com/v1/messages \
    -H "authorization: Bearer $ACCESS_TOKEN" \
    -H "anthropic-version: 2026-10-21" \
    -H "content-type: application/json" \
    -d '{
      "model": "claude-opus-5-6",
      "max_tokens": 1024,
      "messages": [{"role": "user", "content": "Hello from Azure"}]
    }'
  ```

  ```bash CLI
  # Write the Entra-issued access token to a file the CLI can read.
  # Shown for a VM or VM Scale Set (IMDS). On App Service, Functions, or
  # Container Apps, fetch from "$IDENTITY_ENDPOINT?api-version=2019-08-01&resource=api://<APP_ID>"
  # with -H "X-IDENTITY-HEADER: $IDENTITY_HEADER" instead.
  # With multiple user-assigned identities, append &client_id=<IDENTITY_CLIENT_ID>.
  export ANTHROPIC_IDENTITY_TOKEN_FILE=$(mktemp)
  trap 'rm -f "$ANTHROPIC_IDENTITY_TOKEN_FILE"' EXIT
  curl -sS -H "Metadata: true" \
    "http://169.254.169.254/metadata/identity/oauth2/token?api-version=2018-02-01&resource=api://<APP_ID>" \
    | jq -r .access_token > "$ANTHROPIC_IDENTITY_TOKEN_FILE"

  # ANTHROPIC_FEDERATION_RULE_ID, ANTHROPIC_ORGANIZATION_ID, and
  # ANTHROPIC_SERVICE_ACCOUNT_ID are read from the environment.
  # For a rule enabled for all workspaces or more than one, set ANTHROPIC_PROFILE
  # to a federation profile that sets workspace_id.
  ant messages create \
    --model claude-opus-5-6 \
    --max-tokens 1024 \
    --message '{role: user, content: "Hello from Azure"}'
  ```

  ```python Python
  import os

  import anthropic
  import requests
  from anthropic import WorkloadIdentityCredentials

  # The audience app registration's identifier URI (see Register the token audience).
  AUDIENCE = "api://<APP_ID>"


  def fetch_entra_token() -> str:
      """Fetch a managed identity token from the platform's token endpoint."""
      # With multiple user-assigned identities, add client_id=<IDENTITY_CLIENT_ID>
      # to the request params to select one.
      if endpoint := os.environ.get("IDENTITY_ENDPOINT"):
          # App Service, Functions, Container Apps
          response = requests.get(
              endpoint,
              headers={"X-IDENTITY-HEADER": os.environ["IDENTITY_HEADER"]},
              params={"api-version": "2019-08-01", "resource": AUDIENCE},
              timeout=5,
          )
      else:
          # VM or VM Scale Set: Azure Instance Metadata Service (IMDS)
          response = requests.get(
              "http://169.254.169.254/metadata/identity/oauth2/token",
              headers={"Metadata": "true"},
              params={"api-version": "2018-02-01", "resource": AUDIENCE},
              timeout=5,
          )
      response.raise_for_status()
      return response.json()["access_token"]


  client = anthropic.Anthropic(
      credentials=WorkloadIdentityCredentials(
          identity_token_provider=fetch_entra_token,
          federation_rule_id=os.environ["ANTHROPIC_FEDERATION_RULE_ID"],
          organization_id=os.environ["ANTHROPIC_ORGANIZATION_ID"],
          service_account_id=os.environ["ANTHROPIC_SERVICE_ACCOUNT_ID"],
          workspace_id=os.environ.get("ANTHROPIC_WORKSPACE_ID"),
      ),
  )

  message = client.messages.create(
      model="claude-opus-5-6",
      max_tokens=1024,
      messages=[{"role": "user", "content": "Hello from Azure"}],
  )
  print(next(block.text for block in message.content if block.type == "text"))
  ```

  ```typescript TypeScript
  import Anthropic from "@anthropic-ai/sdk";
  import { oidcFederationProvider } from "@anthropic-ai/sdk/lib/credentials/oidc-federation";

  // The audience app registration's identifier URI (see Register the token audience).
  const AUDIENCE = "api://<APP_ID>";

  async function fetchEntraToken(): Promise<string> {
    // App Service, Functions, and Container Apps inject IDENTITY_ENDPOINT;
    // VMs and VM Scale Sets use IMDS.
    // With multiple user-assigned identities, append &client_id=<IDENTITY_CLIENT_ID>.
    const identityEndpoint = process.env.IDENTITY_ENDPOINT;
    const url = identityEndpoint
      ? `${identityEndpoint}?api-version=2019-08-01&resource=${AUDIENCE}`
      : `http://169.254.169.254/metadata/identity/oauth2/token?api-version=2018-02-01&resource=${AUDIENCE}`;
    const headers: Record<string, string> = identityEndpoint
      ? { "X-IDENTITY-HEADER": process.env.IDENTITY_HEADER! }
      : { Metadata: "true" };
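    const response = await fetch(url, { headers });
    // fetch does not reject on HTTP errors, so check the status explicitly.
    if (!response.ok) {
      throw new Error(`Token endpoint returned ${response.status}`);
    }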
    const body = (await response.json()) as { access_token: string };
    return body.access_token;
  }

  const client = new Anthropic({
    credentials: oidcFederationProvider({
      identityTokenProvider: fetchEntraToken,
      federationRuleId: process.env.ANTHROPIC_FEDERATION_RULE_ID!,
      organizationId: process.env.ANTHROPIC_ORGANIZATION_ID!,
      serviceAccountId: process.env.ANTHROPIC_SERVICE_ACCOUNT_ID,
      workspaceId: process.env.ANTHROPIC_WORKSPACE_ID,
      baseURL: "https://api.anthropic.com",
      fetch
    })
  });

  const message = await client.messages.create({
    model: "claude-opus-5-6",
    max_tokens: 1024,
    messages: [{ role: "user", content: "Hello from Azure" }]
  });
  for (const block of message.content) {
    if (block.type === "text") {
      console.log(block.text);
    }
  }
  ```

  ```csharp C#
  using Anthropic.Credentials;
  // ...

  var credentials = new WorkloadIdentityCredentials(new WorkloadIdentityOptions
  {
      FederationRuleId = Environment.GetEnvironmentVariable("ANTHROPIC_FEDERATION_RULE_ID")!,
      OrganizationId = Environment.GetEnvironmentVariable("ANTHROPIC_ORGANIZATION_ID"),
      ServiceAccountId = Environment.GetEnvironmentVariable("ANTHROPIC_SERVICE_ACCOUNT_ID"),
      WorkspaceId = Environment.GetEnvironmentVariable("ANTHROPIC_WORKSPACE_ID"),
      IdentityTokenProvider = new EntraTokenProvider(),
  });
  using var client = new AnthropicClient(new ClientOptions { Credentials = credentials });

  var message = await client.Messages.Create(new()
  {
      Model = Model.ClaudeOpus5_6,
      MaxTokens = 1024,
      Messages = [new UserMessageParam { Content = "Hello from Azure" }],
  });
  foreach (var block in message.Content)
  {
      if (block.Value is TextBlock textBlock)
      {
          Console.WriteLine(textBlock.Text);
      }
  }

  class EntraTokenProvider : IIdentityTokenProvider
  {
      // The audience app registration's identifier URI (see Register the token audience).
      private const string Audience = "api://<APP_ID>";

      private static readonly HttpClient httpClient = new();

      public async Task<string> GetIdentityTokenAsync(CancellationToken ct = default)
      {
          // App Service, Functions, and Container Apps inject IDENTITY_ENDPOINT;
          // VMs and VM Scale Sets use IMDS.
          // With multiple user-assigned identities, append &client_id=<IDENTITY_CLIENT_ID>.
          var identityEndpoint = Environment.GetEnvironmentVariable("IDENTITY_ENDPOINT");
          using var request = identityEndpoint is not null
              ? new HttpRequestMessage(HttpMethod.Get,
                  $"{identityEndpoint}?api-version=2019-08-01&resource={Audience}")
              {
                  Headers = { { "X-IDENTITY-HEADER", Environment.GetEnvironmentVariable("IDENTITY_HEADER") } },
              }
              : new HttpRequestMessage(HttpMethod.Get,
                  $"http://169.254.169.254/metadata/identity/oauth2/token?api-version=2018-02-01&resource={Audience}")
              {
                  Headers = { { "Metadata", "true" } },
              };
          using var response = await httpClient.SendAsync(request, ct);
          response.EnsureSuccessStatusCode();
          using var json = await JsonDocument.ParseAsync(
              await response.Content.ReadAsStreamAsync(ct), default, ct);
          return json.RootElement.GetProperty("access_token").GetString()!;
      }
  }
  ```

  ```go Go
  package main

  import (
  	"context"
  	"encoding/json"
  	"fmt"
  	"net/http"
  	"os"

  	"github.com/anthropics/anthropic-sdk-go/v2"
  	"github.com/anthropics/anthropic-sdk-go/v2/option"
  )

  // The audience app registration's identifier URI (see Register the token audience).
  const audience = "api://<APP_ID>"

  // fetchEntraToken fetches a managed identity token from the platform's token
  // endpoint: IMDS on VMs and VM Scale Sets, or the IDENTITY_ENDPOINT service
  // on App Service, Functions, and Container Apps.
  func fetchEntraToken(ctx context.Context) (string, error) {
  	// With multiple user-assigned identities, append &client_id=<IDENTITY_CLIENT_ID>.
  	tokenURL := "http://169.254.169.254/metadata/identity/oauth2/token" +
  		"?api-version=2018-02-01&resource=" + audience
  	header, value := "Metadata", "true"
  	if endpoint := os.Getenv("IDENTITY_ENDPOINT"); endpoint != "" {
  		tokenURL = endpoint + "?api-version=2019-08-01&resource=" + audience
  		header, value = "X-IDENTITY-HEADER", os.Getenv("IDENTITY_HEADER")
  	}
  	req, err := http.NewRequestWithContext(ctx, http.MethodGet, tokenURL, nil)
  	if err != nil {
  		return "", err
  	}
  	req.Header.Set(header, value)
  	resp, err := http.DefaultClient.Do(req)
  	if err != nil {
  		return "", fmt.Errorf("call token endpoint: %w", err)
  	}
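  	defer resp.Body.Close()
  	// An error response decodes without an access_token, so fail on it here.
  	if resp.StatusCode != http.StatusOK {
  		return "", fmt.Errorf("token endpoint returned %s", resp.Status)
  	}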
  	var body struct {
  		AccessToken string `json:"access_token"`
  	}
  	if err := json.NewDecoder(resp.Body).Decode(&body); err != nil {
  		return "", fmt.Errorf("decode token response: %w", err)
  	}
  	return body.AccessToken, nil
  }

  func main() {
  	client := anthropic.NewClient(
  		option.WithFederationTokenProvider(option.IdentityTokenFunc(fetchEntraToken), option.FederationOptions{
  			FederationRuleID: os.Getenv("ANTHROPIC_FEDERATION_RULE_ID"),
  			OrganizationID:   os.Getenv("ANTHROPIC_ORGANIZATION_ID"),
  			ServiceAccountID: os.Getenv("ANTHROPIC_SERVICE_ACCOUNT_ID"),
  			WorkspaceID:      os.Getenv("ANTHROPIC_WORKSPACE_ID"),
  		}),
  	)

  	message, err := client.Messages.New(context.TODO(), anthropic.MessageNewParams{
  		Model:     anthropic.ModelClaudeOpus5_6,
  		MaxTokens: 1024,
  		Messages: []anthropic.MessageParam{
  			anthropic.NewUserMessage(anthropic.NewTextBlock("Hello from Azure")),
  		},
  	})
  	if err != nil {
  		panic(err)
  	}
  	for _, block := range message.Content {
  		if textBlock, ok := block.AsAny().(anthropic.TextBlock); ok {
  			fmt.Println(textBlock.Text)
  			break
  		}
  	}
  }
  ```

  ```java Java
  import com.anthropic.config.AuthenticationConfig;
  import com.anthropic.config.AuthenticationType;
  import com.anthropic.config.IdentityTokenConfig;
  import com.anthropic.config.InMemoryProfileConfigProvider;
  import com.anthropic.config.ProfileConfig;
  // ...
  import com.fasterxml.jackson.databind.ObjectMapper;
  import java.net.URI;
  import java.net.http.HttpClient;
  import java.net.http.HttpRequest;
  import java.net.http.HttpResponse;

  void main() throws Exception {
      HttpClient http = HttpClient.newHttpClient();
      // The audience app registration's identifier URI (see Register the token audience).
      String audience = "api://<APP_ID>";
      // App Service, Functions, and Container Apps inject IDENTITY_ENDPOINT;
      // VMs and VM Scale Sets use IMDS.
      // With multiple user-assigned identities, append &client_id=<IDENTITY_CLIENT_ID>.
      String identityEndpoint = System.getenv("IDENTITY_ENDPOINT");
      HttpRequest tokenRequest = identityEndpoint != null
          ? HttpRequest.newBuilder(URI.create(identityEndpoint + "?api-version=2019-08-01&resource=" + audience))
              .header("X-IDENTITY-HEADER", System.getenv("IDENTITY_HEADER"))
              .build()
          : HttpRequest.newBuilder(URI.create("http://169.254.169.254/metadata/identity/oauth2/token?api-version=2018-02-01&resource=" + audience))
              .header("Metadata", "true")
              .build();

      // The Java SDK takes the token itself or a file path, not a function; with
      // source("value"), path(...) holds the token. The SDK sends that same token
      // at every refresh of the Anthropic access token, which fails once it has
      // expired or, if it has a jti claim, been used. For a longer-running
      // process, pass source("file") and write a new token to the file before
      // each refresh.
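      var response = http.send(tokenRequest, HttpResponse.BodyHandlers.ofString());
      if (response.statusCode() != 200) {
          throw new IllegalStateException("Token endpoint returned " + response.statusCode());
      }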
      String entraToken = new ObjectMapper().readTree(response.body()).get("access_token").asText();

      AnthropicClient client = AnthropicOkHttpClient.builder()
          .configurationProvider(InMemoryProfileConfigProvider.of(ProfileConfig.builder()
              .organizationId(System.getenv("ANTHROPIC_ORGANIZATION_ID"))
              .workspaceId(System.getenv("ANTHROPIC_WORKSPACE_ID"))
              .authentication(AuthenticationConfig.builder()
                  .type(AuthenticationType.OIDC_FEDERATION)
                  .federationRuleId(System.getenv("ANTHROPIC_FEDERATION_RULE_ID"))
                  .serviceAccountId(System.getenv("ANTHROPIC_SERVICE_ACCOUNT_ID"))
                  .identityToken(IdentityTokenConfig.builder()
                      .source("value")
                      .path(entraToken)
                      .build())
                  .build())
              .build()))
          .build();

      var message = client.messages().create(MessageCreateParams.builder()
          .model(Model.CLAUDE_OPUS_5_6)
          .maxTokens(1024)
          .addUserMessage("Hello from Azure")
          .build());

      IO.println(message.content());
  }
  ```

  ```php PHP
  use Anthropic\Client;
  use Anthropic\Lib\Credentials\CredentialResult;
  use Anthropic\Lib\Credentials\IdentityTokenProvider;
  use Anthropic\Lib\Credentials\TokenCache;
  use Anthropic\Lib\Credentials\WorkloadIdentityCredentials;
  use Anthropic\Messages\Model;

  // The audience app registration's identifier URI (see Register the token audience).
  const AUDIENCE = 'api://<APP_ID>';

  class EntraIdentityToken implements IdentityTokenProvider
  {
      public function getIdentityToken(): string
      {
          // App Service, Functions, and Container Apps inject IDENTITY_ENDPOINT;
          // VMs and VM Scale Sets use IMDS.
          // With multiple user-assigned identities, append &client_id=<IDENTITY_CLIENT_ID>.
          $identityEndpoint = getenv('IDENTITY_ENDPOINT');
          if ($identityEndpoint !== false) {
              $url = $identityEndpoint . '?api-version=2019-08-01&resource=' . AUDIENCE;
              $header = 'X-IDENTITY-HEADER: ' . getenv('IDENTITY_HEADER');
          } else {
              $url = 'http://169.254.169.254/metadata/identity/oauth2/token?api-version=2018-02-01&resource=' . AUDIENCE;
              $header = 'Metadata: true';
          }
          $context = stream_context_create([
              'http' => ['header' => $header . "\r\n"],
          ]);
          $body = json_decode(file_get_contents($url, false, $context), true);
          return $body['access_token'];
      }
  }

  $credentials = new CredentialResult(
      provider: new TokenCache(new WorkloadIdentityCredentials(
          identityProvider: new EntraIdentityToken(),
          federationRuleId: getenv('ANTHROPIC_FEDERATION_RULE_ID'),
          organizationId: getenv('ANTHROPIC_ORGANIZATION_ID'),
          serviceAccountId: getenv('ANTHROPIC_SERVICE_ACCOUNT_ID'),
          workspaceId: getenv('ANTHROPIC_WORKSPACE_ID') ?: null,
      )),
  );
  $client = new Client(credentials: $credentials);

  $message = $client->messages->create(
      model: Model::CLAUDE_OPUS_5_6,
      maxTokens: 1024,
      messages: [['role' => 'user', 'content' => 'Hello from Azure']],
  );
  $textBlock = array_find($message->content, static fn ($block): bool => $block instanceof \Anthropic\Messages\TextBlock);
  echo $textBlock->text, PHP_EOL;
  ```

  ```ruby Ruby
  require "anthropic"
  require "json"
  require "net/http"

  # The audience app registration's identifier URI (see Register the token audience).
  AUDIENCE = "api://<APP_ID>"

  def fetch_entra_token
    # App Service, Functions, and Container Apps inject IDENTITY_ENDPOINT;
    # VMs and VM Scale Sets use IMDS.
    # With multiple user-assigned identities, append &client_id=<IDENTITY_CLIENT_ID>.
    if (endpoint = ENV["IDENTITY_ENDPOINT"])
      url = "#{endpoint}?api-version=2019-08-01&resource=#{AUDIENCE}"
      headers = {"X-IDENTITY-HEADER" => ENV.fetch("IDENTITY_HEADER")}
    else
      url = "http://169.254.169.254/metadata/identity/oauth2/token?api-version=2018-02-01&resource=#{AUDIENCE}"
      headers = {"Metadata" => "true"}
    end
    response = Net::HTTP.get(URI(url), headers)
    JSON.parse(response).fetch("access_token")
  end

  credentials = Anthropic::Credentials::WorkloadIdentity.new(
    identity_token_provider: -> { fetch_entra_token },
    federation_rule_id: ENV.fetch("ANTHROPIC_FEDERATION_RULE_ID"),
    organization_id: ENV.fetch("ANTHROPIC_ORGANIZATION_ID"),
    service_account_id: ENV.fetch("ANTHROPIC_SERVICE_ACCOUNT_ID"),
    workspace_id: ENV["ANTHROPIC_WORKSPACE_ID"]
  )
  client = Anthropic::Client.new(credentials: credentials)

  message = client.messages.create(
    model: Anthropic::Model::CLAUDE_OPUS_5_6,
    max_tokens: 1024,
    messages: [{role: "user", content: "Hello from Azure"}]
  )
  puts message.content.find { |block| block.is_a?(Anthropic::Models::TextBlock) }.text
  ```

  ```rust Rust
  // cargo add reqwest --features json,query
  use std::{env, time::Duration};

  use anthropic::{
      ClientBuilder,
      credentials::{IdentityToken, WorkloadIdentity},
      types::messages::{MessageCreateParams, MessageParam, Model},
  };

  // The audience app registration's identifier URI (see Register the token audience).
  const AUDIENCE: &str = "api://<APP_ID>";

  #[derive(serde::Deserialize)]
  struct TokenResponse {
      access_token: String,
  }

  /// Fetches a managed identity token from the platform's token endpoint.
  async fn fetch_entra_token() -> anyhow::Result<String> {
      let http = reqwest::Client::new();
      // With multiple user-assigned identities, add client_id=<IDENTITY_CLIENT_ID>
      // to the query to select one.
      let request = if let Ok(endpoint) = env::var("IDENTITY_ENDPOINT") {
          // App Service, Functions, Container Apps
          http.get(endpoint)
              .header("X-IDENTITY-HEADER", env::var("IDENTITY_HEADER")?)
              .query(&[("api-version", "2019-08-01"), ("resource", AUDIENCE)])
      } else {
          // VM or VM Scale Set: Azure Instance Metadata Service (IMDS)
          http.get("http://169.254.169.254/metadata/identity/oauth2/token")
              .header("Metadata", "true")
              .query(&[("api-version", "2018-02-01"), ("resource", AUDIENCE)])
      };
      let response = request.timeout(Duration::from_secs(5)).send().await?;
      let token: TokenResponse = response.error_for_status()?.json().await?;
      Ok(token.access_token)
  }

  #[tokio::main]
  async fn main() -> anyhow::Result<()> {
      let workload = WorkloadIdentity::builder()
          .identity_token(IdentityToken::from_fn(fetch_entra_token))
          .federation_rule_id(env::var("ANTHROPIC_FEDERATION_RULE_ID")?)
          .organization_id(env::var("ANTHROPIC_ORGANIZATION_ID")?)
          .service_account_id(env::var("ANTHROPIC_SERVICE_ACCOUNT_ID")?)
          .workspace_id(env::var("ANTHROPIC_WORKSPACE_ID").unwrap_or_default())
          .build();
      let client = ClientBuilder::from_env().credentials(workload).build()?;

      let question = MessageParam::user("Hello from Azure");
      let params = MessageCreateParams::builder()
          .model(Model::ClaudeOpus5_6)
          .max_tokens(1024)
          .messages([question])
          .build();
      let message = client.messages().create(params).await?;
      println!("{}", message.text());
      Ok(())
  }
  ```
</CodeGroup>

### Verify the setup

From your Azure resource, run the sample in [Acquire and use the token](https://platform.claude.com/docs/en/manage-claude/wif-providers/azure#acquire-and-use-the-token). A successful exchange returns a `200` with an `access_token` starting with `sk-ant-oat01-` and an `expires_in` value in seconds.

If the exchange fails with the opaque `401` `authentication_error` response (message `Authentication failed`), check the [authentication history page](https://platform.claude.com/keys/workload-identity?tab=history) in the Claude Console for the deny reason. Then decode the Entra token (see [Troubleshoot a failed exchange](https://platform.claude.com/docs/en/manage-claude/wif-reference#troubleshoot-a-failed-exchange) for the command) and check the most common Azure-side causes:

* **Issuer mismatch:** The registered `issuer_url` must match the token’s `iss` claim exactly. A v2.0 token carries `https://login.microsoftonline.com/<TENANT_ID>/v2.0`. If the decoded `ver` claim is `1.0`, see [If your tokens are v1.0](https://platform.claude.com/docs/en/manage-claude/wif-providers/azure#if-your-tokens-are-v1-0).
* **Token lifetime:** Managed identity tokens can span up to 24 hours between `iat` and `exp`. If the issuer’s `max_jwt_lifetime_seconds` is still the wizard’s `7500` (or the 1-hour default), raise it to `86400` as described in [Configure Anthropic](https://platform.claude.com/docs/en/manage-claude/wif-providers/azure#configure-anthropic).
* **Audience mismatch:** The rule’s `audience` must equal the token’s `aud` exactly: the audience app registration’s client ID for the v2.0 tokens this guide configures.
* **Claim name mismatch:** A rule that matches on a claim the token does not carry never passes. A v1.0 token carries the client ID in `appid`, not `azp`. See [If your tokens are v1.0](https://platform.claude.com/docs/en/manage-claude/wif-providers/azure#if-your-tokens-are-v1-0).
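
The four checks above can be scripted locally. The following is a minimal sketch, not Anthropic’s validation logic. The `decode_claims` and `diagnose` helpers are hypothetical, and the sketch assumes exact string comparison for `iss` and `aud`.

```python
import base64
import json


def decode_claims(jwt: str) -> dict:
    """Hypothetical helper: read a JWT payload. The signature is NOT verified."""
    payload = jwt.split(".")[1]
    payload += "=" * (-len(payload) % 4)  # Restore the stripped base64url padding.
    return json.loads(base64.urlsafe_b64decode(payload))


def diagnose(
    claims: dict,
    issuer_url: str,
    max_jwt_lifetime_seconds: int,
    audience: str,
    rule_claim_names: list[str],
) -> list[str]:
    """Hypothetical helper: list likely Azure-side causes of a failed exchange."""
    problems = []
    # Assumption: iss and aud are compared as exact strings.
    if claims.get("iss") != issuer_url:
        problems.append(f"issuer mismatch: token iss is {claims.get('iss')!r}")
    if "iat" in claims and "exp" in claims:
        lifetime = claims["exp"] - claims["iat"]
        if lifetime > max_jwt_lifetime_seconds:
            problems.append(f"token lifetime: {lifetime}s exceeds the issuer limit")
    if claims.get("aud") != audience:
        problems.append(f"audience mismatch: token aud is {claims.get('aud')!r}")
    for name in rule_claim_names:
        if name not in claims:
            problems.append(f"claim name mismatch: token has no {name!r} claim")
    return problems
```

Pass the decoded Entra token along with the values from your issuer and rule. An empty list rules out only these four causes, so the authentication history page remains the source for the actual deny reason.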

## Use Entra Workload Identity on AKS

Use this path when your workload runs in an AKS pod. Entra Workload Identity federates a Kubernetes service account with a user-assigned managed identity. Kubernetes projects a service account token (signed by the AKS cluster’s OIDC issuer) into the pod at the path in `AZURE_FEDERATED_TOKEN_FILE`.

That projected token is not an Entra-issued token. To stay on the Entra-mediated path described on this page, the workload performs a two-hop exchange:

1. It redeems the projected token at `https://login.microsoftonline.com/<TENANT_ID>/oauth2/v2.0/token` (federated `client_credentials` grant) for an Entra-issued access token.
2. It passes that Entra token to the SDK as the identity token.

<Tip>
  AKS pods can alternatively skip the Entra exchange and present the Kubernetes-projected service account token to Anthropic directly. That path registers your AKS cluster’s OIDC issuer with Anthropic instead of your Entra tenant. See [Use WIF with Kubernetes](https://platform.claude.com/docs/en/manage-claude/wif-providers/kubernetes) for that flow.
</Tip>
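
Because an AKS pod handles two different JWTs, it helps to confirm which one you are holding before sending it to Anthropic. This sketch tells them apart by the decoded `iss` claim. The `token_source` helper and its return labels are hypothetical, and it assumes the v2.0 Entra issuer format used on this page.

```python
def token_source(claims: dict, tenant_id: str, aks_oidc_issuer: str) -> str:
    """Hypothetical helper: classify a decoded JWT by the issuer that signed it."""
    # Assumption: the tenant issues v2.0 tokens, as configured in this guide.
    entra_issuer = f"https://login.microsoftonline.com/{tenant_id}/v2.0"
    iss = claims.get("iss")
    if iss == entra_issuer:
        return "entra"  # Matches an issuer record for your Entra tenant.
    if iss == aks_oidc_issuer:
        return "aks-projected"  # Needs the Entra hop, or the Kubernetes flow.
    return "unknown"
```

A result of `aks-projected` means the token still has to be redeemed with Entra before an Entra issuer record can accept it.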

### Configure Entra Workload Identity

<Steps>
  <Step title="Enable the OIDC issuer and workload identity on your cluster">
    Enabling workload identity installs the `azure-workload-identity` mutating webhook for you. Deploy it manually only on non-AKS clusters. Capture the cluster’s OIDC issuer URL for the federated credential you create in a later step.

    ```bash
    az aks update \
      --resource-group <RESOURCE_GROUP> \
      --name <CLUSTER_NAME> \
      --enable-oidc-issuer \
      --enable-workload-identity

    AKS_OIDC_ISSUER=$(az aks show \
      --resource-group <RESOURCE_GROUP> \
      --name <CLUSTER_NAME> \
      --query oidcIssuerProfile.issuerUrl -o tsv)
    ```
  </Step>

  <Step title="Create a user-assigned managed identity">
    Capture two values from the identity. The **Client ID** goes into the service account annotation, and the webhook injects it into the pod as `AZURE_CLIENT_ID`. The **Object (principal) ID** appears as the `oid` claim that your Anthropic federation rule matches.

    ```bash
    az identity create \
      --resource-group <RESOURCE_GROUP> \
      --name claude-inference-identity \
      --location <LOCATION>

    # Goes in the service account annotation; injected into the pod as AZURE_CLIENT_ID.
    IDENTITY_CLIENT_ID=$(az identity show \
      --resource-group <RESOURCE_GROUP> \
      --name claude-inference-identity \
      --query clientId -o tsv)

    # Appears as the oid claim that your federation rule matches.
    IDENTITY_OBJECT_ID=$(az identity show \
      --resource-group <RESOURCE_GROUP> \
      --name claude-inference-identity \
      --query principalId -o tsv)
    ```
  </Step>

  <Step title="Create the annotated Kubernetes service account">
    The `azure-workload-identity` webhook reads the `azure.workload.identity/client-id` annotation to inject `AZURE_CLIENT_ID` into the pod. The samples in [Acquire and use the token on AKS](https://platform.claude.com/docs/en/manage-claude/wif-providers/azure#acquire-and-use-the-token-2) read that variable from the environment. The `inference` namespace must exist before you apply this manifest.

    ```yaml
    apiVersion: v1
    kind: ServiceAccount
    metadata:
      name: claude-inference
      namespace: inference
      annotations:
        azure.workload.identity/client-id: <IDENTITY_CLIENT_ID>
    ```
  </Step>

  <Step title="Create the federated credential on the managed identity">
    The federated credential trusts your cluster’s OIDC issuer for that specific service account. The `--audience api://AzureADTokenExchange` value is Entra’s fixed audience for incoming Kubernetes service account tokens. It is unrelated to the Claude API audience you registered earlier.

    ```bash
    az identity federated-credential create \
      --resource-group <RESOURCE_GROUP> \
      --identity-name claude-inference-identity \
      --name claude-inference-aks \
      --issuer "$AKS_OIDC_ISSUER" \
      --subject system:serviceaccount:inference:claude-inference \
      --audience api://AzureADTokenExchange
    ```
  </Step>

  <Step title="Label the pod and set its service account">
    The pod must carry the `azure.workload.identity/use: "true"` label and run as the annotated service account. The webhook then injects `AZURE_FEDERATED_TOKEN_FILE`, `AZURE_CLIENT_ID`, and `AZURE_TENANT_ID` into the pod. The file at `AZURE_FEDERATED_TOKEN_FILE` contains the Kubernetes-projected service account token, signed by the AKS cluster’s OIDC issuer.

    ```yaml
    apiVersion: v1
    kind: Pod
    metadata:
      name: inference-worker
      namespace: inference
      labels:
        azure.workload.identity/use: "true"
    spec:
      serviceAccountName: claude-inference
      containers:
        - name: app
          image: your-registry/inference-worker:latest
    ```
  </Step>

  <Step title="Decode a sample token">
    Your Anthropic federation rule evaluates the Entra-issued token returned by the `client_credentials` exchange, not the projected token in `AZURE_FEDERATED_TOKEN_FILE`. From inside a labeled pod, fetch the Entra token as shown in [Acquire and use the token on AKS](https://platform.claude.com/docs/en/manage-claude/wif-providers/azure#acquire-and-use-the-token-2) and decode the result. It carries the same claim shape as the managed identity path:

    ```json
    {
      "iss": "https://login.microsoftonline.com/<TENANT_ID>/v2.0",
      "sub": "9f8e7d6c-1a2b-3c4d-5e6f-...",
      "aud": "<APP_ID>",
      "oid": "9f8e7d6c-1a2b-3c4d-5e6f-...",
      "tid": "<TENANT_ID>",
      "azp": "<IDENTITY_CLIENT_ID>",
      "ver": "2.0",
      "exp": 1775527120
    }
    ```

    `sub` and `oid` are the managed identity’s object ID, `aud` is the audience app registration’s client ID, and `azp` is the managed identity’s client ID (the value of `AZURE_CLIENT_ID`). The lifetime differs from the managed identity path. `client_credentials` tokens default to a random 60- to 90-minute window between `iat` and `exp`, not 24 hours.
  </Step>
</Steps>
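
The steps above work only if the webhook injected its variables and the projected token agrees with the federated credential’s issuer, subject, and audience. The following preflight sketch checks that from inside the pod. The `preflight` helper is hypothetical, and it assumes the projected token uses the `api://AzureADTokenExchange` audience from the federated credential step.

```python
import base64
import json
from collections.abc import Mapping
from pathlib import Path

INJECTED = ("AZURE_FEDERATED_TOKEN_FILE", "AZURE_CLIENT_ID", "AZURE_TENANT_ID")
# Assumption: the audience set on the federated credential.
EXCHANGE_AUDIENCE = "api://AzureADTokenExchange"


def preflight(
    env: Mapping[str, str], aks_oidc_issuer: str, namespace: str, service_account: str
) -> list[str]:
    """Hypothetical helper: compare the projected token to the federated credential."""
    missing = [name for name in INJECTED if not env.get(name)]
    if missing:
        # Often a missing pod label or service account annotation.
        return [f"not injected: {name}" for name in missing]

    jwt = Path(env["AZURE_FEDERATED_TOKEN_FILE"]).read_text().strip()
    payload = jwt.split(".")[1]
    payload += "=" * (-len(payload) % 4)  # Restore base64url padding.
    claims = json.loads(base64.urlsafe_b64decode(payload))  # Signature not verified.

    # The aud claim can be a single string or a list of strings.
    aud = claims.get("aud", [])
    audiences = [aud] if isinstance(aud, str) else aud

    problems = []
    if claims.get("iss") != aks_oidc_issuer:
        problems.append("iss does not match the federated credential issuer")
    if claims.get("sub") != f"system:serviceaccount:{namespace}:{service_account}":
        problems.append("sub does not match the federated credential subject")
    if EXCHANGE_AUDIENCE not in audiences:
        problems.append("aud does not include the token exchange audience")
    return problems
```

With the names used in these steps, call `preflight(os.environ, aks_oidc_issuer, "inference", "claude-inference")`, where `aks_oidc_issuer` is the value captured in `AKS_OIDC_ISSUER`.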

### Configure Anthropic

In the Claude Console, go to the [Workload identity](https://platform.claude.com/keys/workload-identity) page (`platform.claude.com/keys/workload-identity`), click **Connect workload**, and select the **Microsoft Entra** tile. The wizard registers the issuer, creates a service account, and creates a federation rule for you.

Use the following values whether you enter them in the wizard or send them to the [Admin API](https://platform.claude.com/docs/en/manage-claude/wif-admin-api):

**Federation issuer:** Select **v2.0 (login.microsoftonline.com)** in the wizard’s **Token issuer** selector. (The selector defaults to v1. That default serves tenants whose existing registrations emit v1.0 tokens.) Entra publishes an OIDC discovery document at the tenant-specific issuer URL, so use discovery mode. Each Microsoft Entra tenant you federate needs its own issuer record.

```json
{
  "name": "azure-prod-tenant",
  "issuer_url": "https://login.microsoftonline.com/<TENANT_ID>/v2.0",
  "jwks": { "type": "discovery" },
  "max_jwt_lifetime_seconds": 7500
}
```
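
To confirm discovery mode can resolve your tenant before you register it, you can fetch the document yourself. This sketch assumes the standard OIDC path, `/.well-known/openid-configuration`, appended to the issuer URL. The helper names are hypothetical.

```python
import json
import urllib.request


def entra_issuer_url(tenant_id: str) -> str:
    """Hypothetical helper: the v2.0 issuer URL for one tenant."""
    return f"https://login.microsoftonline.com/{tenant_id}/v2.0"


def discovery_url(issuer: str) -> str:
    # Assumption: the standard OIDC discovery location under the issuer.
    return issuer.rstrip("/") + "/.well-known/openid-configuration"


def fetch_discovery(issuer: str) -> dict:
    """Download the discovery document. Requires network access."""
    with urllib.request.urlopen(discovery_url(issuer), timeout=5) as response:
        return json.load(response)


def discovery_matches(issuer: str, document: dict) -> bool:
    """True if the document names this exact issuer and advertises signing keys."""
    return document.get("issuer") == issuer and bool(document.get("jwks_uri"))
```

For example, `discovery_matches(issuer, fetch_discovery(issuer))` should be `True` for the value you put in `issuer_url`. Use the tenant ID GUID rather than a domain name, because tokens carry the GUID form in `iss`.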

<Warning>
  The **Connect workload** wizard’s **Microsoft Entra** tile creates the issuer with `max_jwt_lifetime_seconds` set to `7500` (a little over 2 hours). That value covers the default 60- to 90-minute lifetime of `client_credentials` tokens. A tenant token-lifetime policy or Continuous Access Evaluation (CAE) can extend that lifetime. If your decoded token’s `exp` minus `iat` exceeds 7,500 seconds, edit the issuer on the **Issuers** tab of the [Workload identity](https://platform.claude.com/keys/workload-identity) page in the Claude Console and raise `max_jwt_lifetime_seconds` to match. Until you do, exchanges fail with the opaque `401` `authentication_error` response (message `Authentication failed`). If your tenant also runs managed identity workloads from [Use a managed identity](https://platform.claude.com/docs/en/manage-claude/wif-providers/azure#use-a-managed-identity), use that section’s `86400` value, which covers both paths.
</Warning>

A longer accepted lifetime means a leaked Entra token stays exchangeable for longer. If a token leaks, disable the federation rule. A tight `oid` match limits which identities can exchange a token, as described in [Scope your rule](https://platform.claude.com/docs/en/manage-claude/wif-providers/azure#scope-your-rule).
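
One way to balance those two concerns is to raise the limit only as far as your observed tokens require. This sketch picks that value from decoded sample tokens. The `required_max_lifetime` helper is hypothetical, and it assumes your samples include the longest-lived tokens your tenant issues.

```python
WIZARD_DEFAULT_SECONDS = 7500  # Value set by the Microsoft Entra tile.


def required_max_lifetime(
    samples: list[dict], current: int = WIZARD_DEFAULT_SECONDS
) -> int:
    """Hypothetical helper: keep `current` unless a sampled token outlives it."""
    # Assumption: the samples cover the longest-lived tokens in the tenant.
    longest = max(claims["exp"] - claims["iat"] for claims in samples)
    return max(current, longest)


# A 90-minute client_credentials token (5,400 seconds) fits the wizard value.
print(required_max_lifetime([{"iat": 0, "exp": 90 * 60}]))  # 7500
# A 24-hour managed identity token does not.
print(required_max_lifetime([{"iat": 0, "exp": 24 * 3600}]))  # 86400
```

Default `client_credentials` lifetimes vary from token to token, so sample several tokens rather than one.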

**Federation rule:** Match on the managed identity’s object ID and your tenant ID. For the v2.0 tokens this guide configures, the `audience` value is the audience app registration’s client ID (the `<APP_ID>` GUID from [Register the token audience](https://platform.claude.com/docs/en/manage-claude/wif-providers/azure#register-the-token-audience)). Use the exact `aud` value from your decoded token.

```json
{
  "name": "azure-inference-worker",
  "issuer_id": "fdis_...",
  "match": {
    "audience": "<APP_ID>",
    "claims": {
      "oid": "9f8e7d6c-1a2b-3c4d-5e6f-...",
      "tid": "<TENANT_ID>"
    }
  },
  "target": {
    "type": "service_account",
    "service_account_id": "svac_..."
  },
  "workspace_id": "wrkspc_...",
  "oauth_scope": "workspace:developer",
  "token_lifetime_seconds": 600
}
```

`token_lifetime_seconds` is the lifetime of the Anthropic access token the exchange returns, not of the Entra token. The SDK refreshes the access token for you.
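
To see how the `match` block narrows which tokens qualify, the following sketch approximates it against decoded claims. The `rule_matches` helper and the sample values are hypothetical. It assumes exact equality on the audience and on every listed claim, and it is not the server’s implementation.

```python
def rule_matches(match: dict, claims: dict) -> bool:
    """Hypothetical approximation of a federation rule's match block."""
    # Assumption: audience and claims are compared by exact equality.
    if claims.get("aud") != match["audience"]:
        return False
    # A claim the token does not carry can never satisfy the rule.
    return all(
        name in claims and claims[name] == expected
        for name, expected in match.get("claims", {}).items()
    )


# Placeholder values, standing in for real GUIDs.
match = {"audience": "app-id", "claims": {"oid": "identity-a", "tid": "tenant-1"}}
print(rule_matches(match, {"aud": "app-id", "oid": "identity-a", "tid": "tenant-1"}))  # True
print(rule_matches(match, {"aud": "app-id", "oid": "identity-b", "tid": "tenant-1"}))  # False
```

The second token has the right audience and tenant but a different `oid`. Every workload in the tenant requests tokens for the same audience, so `oid` is what limits the rule to one identity.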

### Acquire and use the token

At runtime, the pod performs the two-hop exchange. It sends the Kubernetes-projected token (the file at `AZURE_FEDERATED_TOKEN_FILE`) to Entra’s token endpoint as a federated `client_credentials` assertion. It then exchanges the resulting Entra access token at `POST /v1/oauth/token`. The SDK handles the second exchange and the refresh loop when you supply the identity token option, as shown in the following examples: `identity_token_provider` (Python and Ruby), `identityTokenProvider` (TypeScript), `identityProvider` (PHP), `IdentityTokenProvider` (C#), `option.WithFederationTokenProvider()` (Go), `IdentityTokenConfig` (Java), or `.identity_token()` (Rust). Where that option takes a token provider, the SDK calls it again for each refresh.
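
The refresh behavior can be sketched as a small cache that calls the provider again each time it refreshes the access token. This is an illustration, not the SDK’s code. The `AccessTokenCache` class, its `exchange` callback, and its `margin_seconds` parameter belong to the sketch.

```python
import time
from collections.abc import Callable


class AccessTokenCache:
    """Hypothetical model of a refresh loop; not the SDK implementation."""

    def __init__(
        self,
        provider: Callable[[], str],  # Hop 1: returns an Entra token.
        exchange: Callable[[str], tuple[str, int]],  # Hop 2: (access_token, expires_in).
        margin_seconds: int,  # Refresh this long before expiry.
        clock: Callable[[], float] = time.monotonic,
    ) -> None:
        self._provider = provider
        self._exchange = exchange
        self._margin = margin_seconds
        self._clock = clock
        self._token = ""
        self._refresh_at = float("-inf")  # Forces an exchange on first use.

    def get(self) -> str:
        if self._clock() >= self._refresh_at:
            # Each refresh asks the provider again instead of reusing an old token.
            self._token, expires_in = self._exchange(self._provider())
            self._refresh_at = self._clock() + expires_in - self._margin
        return self._token
```

Kubernetes rotates the projected token file, so a provider should read `AZURE_FEDERATED_TOKEN_FILE` on every call rather than once at startup.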

Two different client IDs appear in the samples. `<APP_ID>` is the audience app registration’s client ID from [Register the token audience](https://platform.claude.com/docs/en/manage-claude/wif-providers/azure#register-the-token-audience). The scope `api://<APP_ID>/.default` asks Entra for a token addressed to that audience. `AZURE_CLIENT_ID`, which the webhook injects, is the managed identity’s client ID and identifies the caller. Do not substitute one for the other.
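
The following sketch shows where each ID lands in the Entra token request and rejects the case where the same value is passed for both. The `entra_token_form` helper and its parameter names are hypothetical.

```python
def entra_token_form(app_id: str, azure_client_id: str, projected_token: str) -> dict:
    """Hypothetical helper: form fields for the federated client_credentials request."""
    if app_id == azure_client_id:
        raise ValueError("audience app ID and managed identity client ID must differ")
    return {
        "grant_type": "client_credentials",
        # Who is calling: the managed identity (appears as azp in the token).
        "client_id": azure_client_id,
        # Who the token is for: the audience app registration (appears as aud).
        "scope": f"api://{app_id}/.default",
        "client_assertion_type": "urn:ietf:params:oauth:client-assertion-type:jwt-bearer",
        "client_assertion": projected_token,
    }
```

The guard does not catch two distinct values passed in the wrong order, so compare `aud` and `azp` in a decoded token to confirm.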

<Tip>
  If your workload already uses the Azure Identity client library, get the Entra token from it (`DefaultAzureCredential` with the scope `api://<APP_ID>/.default`) instead of calling Entra’s token endpoint yourself. Supply it the way the examples do, through `identity_token_provider` (Python and Ruby), `identityTokenProvider` (TypeScript), `identityProvider` (PHP), `IdentityTokenProvider` (C#), `option.WithFederationTokenProvider()` (Go), `IdentityTokenConfig` (Java), or `.identity_token()` (Rust). The library reads the same `AZURE_FEDERATED_TOKEN_FILE`, `AZURE_CLIENT_ID`, and `AZURE_TENANT_ID` environment variables and handles the Entra exchange.
</Tip>
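
A minimal Python sketch of that approach, assuming the `azure-identity` and `anthropic` packages are installed. The `entra_token_provider` and `build_client` helpers are hypothetical. The Anthropic credential options mirror the Python sample on this page.

```python
import os
from collections.abc import Callable

SCOPE = "api://<APP_ID>/.default"


def entra_token_provider(credential, scope: str = SCOPE) -> Callable[[], str]:
    """Hypothetical helper: adapt an Azure credential to a zero-argument provider."""
    # get_token returns an access token object; .token is the JWT string.
    return lambda: credential.get_token(scope).token


def build_client():
    """Hypothetical helper: a client whose Entra token comes from Azure Identity."""
    # Assumption: azure-identity and anthropic are installed in the pod image.
    import anthropic
    from anthropic import WorkloadIdentityCredentials
    from azure.identity import DefaultAzureCredential

    return anthropic.Anthropic(
        credentials=WorkloadIdentityCredentials(
            identity_token_provider=entra_token_provider(DefaultAzureCredential()),
            federation_rule_id=os.environ["ANTHROPIC_FEDERATION_RULE_ID"],
            organization_id=os.environ["ANTHROPIC_ORGANIZATION_ID"],
            service_account_id=os.environ["ANTHROPIC_SERVICE_ACCOUNT_ID"],
            workspace_id=os.environ.get("ANTHROPIC_WORKSPACE_ID"),
        ),
    )
```

The credential is created once and reused, while `get_token` runs each time the provider is called.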

<CodeGroup>
  ```bash cURL
  # 1. Exchange the Kubernetes-projected token (at $AZURE_FEDERATED_TOKEN_FILE)
  #    for an Entra-issued JWT.
  ENTRA_JWT=$(curl -sS "https://login.microsoftonline.com/$AZURE_TENANT_ID/oauth2/v2.0/token" \
    -d grant_type=client_credentials \
    -d "client_id=$AZURE_CLIENT_ID" \
    --data-urlencode "scope=api://<APP_ID>/.default" \
    -d client_assertion_type=urn:ietf:params:oauth:client-assertion-type:jwt-bearer \
    --data-urlencode "client_assertion@$AZURE_FEDERATED_TOKEN_FILE" \
    | jq -r .access_token)

  # 2. Exchange the Entra JWT for an Anthropic access token.
  ACCESS_TOKEN=$(curl -sS https://api.anthropic.com/v1/oauth/token \
    -H "content-type: application/json" \
    -d @- <<JSON | jq -r .access_token
  {
    "grant_type": "urn:ietf:params:oauth:grant-type:jwt-bearer",
    "assertion": "$ENTRA_JWT",
    "federation_rule_id": "$ANTHROPIC_FEDERATION_RULE_ID",
    "organization_id": "$ANTHROPIC_ORGANIZATION_ID",
    "service_account_id": "$ANTHROPIC_SERVICE_ACCOUNT_ID",
    "workspace_id": "$ANTHROPIC_WORKSPACE_ID"
  }
  JSON
  )

  # 3. Call the Claude API.
  curl -sS https://api.anthropic.com/v1/messages \
    -H "authorization: Bearer $ACCESS_TOKEN" \
    -H "anthropic-version: 2026-10-21" \
    -H "content-type: application/json" \
    -d '{
      "model": "claude-opus-5-6",
      "max_tokens": 1024,
      "messages": [{"role": "user", "content": "Hello from Azure"}]
    }'
  ```

  ```bash CLI
  # 1. Exchange the Kubernetes-projected token for an Entra-issued access
  # token and write it to a temp file the CLI can read.
  export ANTHROPIC_IDENTITY_TOKEN_FILE=$(mktemp)
  trap 'rm -f "$ANTHROPIC_IDENTITY_TOKEN_FILE"' EXIT
  curl -sS "https://login.microsoftonline.com/$AZURE_TENANT_ID/oauth2/v2.0/token" \
    -d client_id="$AZURE_CLIENT_ID" \
    -d grant_type=client_credentials \
    --data-urlencode "scope=api://<APP_ID>/.default" \
    -d client_assertion_type=urn:ietf:params:oauth:client-assertion-type:jwt-bearer \
    --data-urlencode client_assertion@"$AZURE_FEDERATED_TOKEN_FILE" \
    | jq -r .access_token > "$ANTHROPIC_IDENTITY_TOKEN_FILE"

  # 2. Call the Claude API. ANTHROPIC_FEDERATION_RULE_ID,
  # ANTHROPIC_ORGANIZATION_ID, and ANTHROPIC_SERVICE_ACCOUNT_ID are read
  # from the environment.
  # For a rule enabled for all workspaces or more than one, set ANTHROPIC_PROFILE
  # to a federation profile that sets workspace_id.
  ant messages create \
    --model claude-opus-5-6 \
    --max-tokens 1024 \
    --message '{role: user, content: "Hello from Azure"}'
  ```

  ```python Python
  import os
  from pathlib import Path

  import anthropic
  import requests
  from anthropic import WorkloadIdentityCredentials


  def fetch_entra_token_via_federation() -> str:
      # Read on every call so a rotated projected token is picked up.
      federated_token = Path(os.environ["AZURE_FEDERATED_TOKEN_FILE"]).read_text().strip()
      response = requests.post(
          f"https://login.microsoftonline.com/{os.environ['AZURE_TENANT_ID']}/oauth2/v2.0/token",
          data={
              "client_id": os.environ["AZURE_CLIENT_ID"],
              "grant_type": "client_credentials",
              "scope": "api://<APP_ID>/.default",
              "client_assertion_type": "urn:ietf:params:oauth:client-assertion-type:jwt-bearer",
              "client_assertion": federated_token,
          },
          timeout=5,
      )
      response.raise_for_status()
      return response.json()["access_token"]


  client = anthropic.Anthropic(
      credentials=WorkloadIdentityCredentials(
          identity_token_provider=fetch_entra_token_via_federation,
          federation_rule_id=os.environ["ANTHROPIC_FEDERATION_RULE_ID"],
          organization_id=os.environ["ANTHROPIC_ORGANIZATION_ID"],
          service_account_id=os.environ["ANTHROPIC_SERVICE_ACCOUNT_ID"],
          workspace_id=os.environ.get("ANTHROPIC_WORKSPACE_ID"),
      ),
  )

  message = client.messages.create(
      model="claude-opus-5-6",
      max_tokens=1024,
      messages=[{"role": "user", "content": "Hello from Azure"}],
  )
  print(next(block.text for block in message.content if block.type == "text"))
  ```

  ```typescript TypeScript
  import Anthropic from "@anthropic-ai/sdk";
  import { oidcFederationProvider } from "@anthropic-ai/sdk/lib/credentials/oidc-federation";
  import { readFile } from "node:fs/promises";

  async function fetchEntraTokenViaFederation(): Promise<string> {
    const federatedToken = await readFile(process.env.AZURE_FEDERATED_TOKEN_FILE!, "utf8");
    const response = await fetch(
      `https://login.microsoftonline.com/${process.env.AZURE_TENANT_ID}/oauth2/v2.0/token`,
      {
        method: "POST",
        headers: { "content-type": "application/x-www-form-urlencoded" },
        body: new URLSearchParams({
          client_id: process.env.AZURE_CLIENT_ID!,
          grant_type: "client_credentials",
          scope: "api://<APP_ID>/.default",
          client_assertion_type: "urn:ietf:params:oauth:client-assertion-type:jwt-bearer",
          client_assertion: federatedToken
        })
      }
    );
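    if (!response.ok) {
      throw new Error(`Entra token request failed: ${response.status} ${await response.text()}`);
    }
    const body = (await response.json()) as { access_token: string };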
    return body.access_token;
  }

  const client = new Anthropic({
    credentials: oidcFederationProvider({
      identityTokenProvider: fetchEntraTokenViaFederation,
      federationRuleId: process.env.ANTHROPIC_FEDERATION_RULE_ID!,
      organizationId: process.env.ANTHROPIC_ORGANIZATION_ID!,
      serviceAccountId: process.env.ANTHROPIC_SERVICE_ACCOUNT_ID,
      workspaceId: process.env.ANTHROPIC_WORKSPACE_ID,
      baseURL: "https://api.anthropic.com",
      fetch
    })
  });

  const message = await client.messages.create({
    model: "claude-opus-5-6",
    max_tokens: 1024,
    messages: [{ role: "user", content: "Hello from Azure" }]
  });
  for (const block of message.content) {
    if (block.type === "text") {
      console.log(block.text);
    }
  }
  ```

  ```csharp C#
  using System.Text.Json;
  using Anthropic.Credentials;
  // ...

  var credentials = new WorkloadIdentityCredentials(new WorkloadIdentityOptions
  {
      FederationRuleId = Environment.GetEnvironmentVariable("ANTHROPIC_FEDERATION_RULE_ID")!,
      OrganizationId = Environment.GetEnvironmentVariable("ANTHROPIC_ORGANIZATION_ID"),
      ServiceAccountId = Environment.GetEnvironmentVariable("ANTHROPIC_SERVICE_ACCOUNT_ID"),
      WorkspaceId = Environment.GetEnvironmentVariable("ANTHROPIC_WORKSPACE_ID"),
      IdentityTokenProvider = new EntraFederationTokenProvider(),
  });
  using var client = new AnthropicClient(new ClientOptions { Credentials = credentials });

  var message = await client.Messages.Create(new()
  {
      Model = Model.ClaudeOpus5_6,
      MaxTokens = 1024,
      Messages = [new UserMessageParam { Content = "Hello from Azure" }],
  });
  foreach (var block in message.Content)
  {
      if (block.Value is TextBlock textBlock)
      {
          Console.WriteLine(textBlock.Text);
      }
  }

  class EntraFederationTokenProvider : IIdentityTokenProvider
  {
      private static readonly HttpClient Http = new();

      public async Task<string> GetIdentityTokenAsync(CancellationToken ct = default)
      {
          var federatedToken = await File.ReadAllTextAsync(
              Environment.GetEnvironmentVariable("AZURE_FEDERATED_TOKEN_FILE")!, ct);
          var tenantId = Environment.GetEnvironmentVariable("AZURE_TENANT_ID");
          var form = new FormUrlEncodedContent(new Dictionary<string, string>
          {
              ["client_id"] = Environment.GetEnvironmentVariable("AZURE_CLIENT_ID")!,
              ["grant_type"] = "client_credentials",
              ["scope"] = "api://<APP_ID>/.default",
              ["client_assertion_type"] = "urn:ietf:params:oauth:client-assertion-type:jwt-bearer",
              ["client_assertion"] = federatedToken,
          });
          var response = await Http.PostAsync(
              $"https://login.microsoftonline.com/{tenantId}/oauth2/v2.0/token", form, ct);
          response.EnsureSuccessStatusCode();
          using var json = await JsonDocument.ParseAsync(
              await response.Content.ReadAsStreamAsync(ct), default, ct);
          return json.RootElement.GetProperty("access_token").GetString()!;
      }
  }
  ```

  ```go Go
  package main

  import (
  	"context"
  	"encoding/json"
  	"fmt"
  	"net/http"
  	"net/url"
  	"os"
  	"strings"

  	"github.com/anthropics/anthropic-sdk-go/v2"
  	"github.com/anthropics/anthropic-sdk-go/v2/option"
  )

  func fetchEntraTokenViaFederation(ctx context.Context) (string, error) {
  	federatedToken, err := os.ReadFile(os.Getenv("AZURE_FEDERATED_TOKEN_FILE"))
  	if err != nil {
  		return "", err
  	}
  	form := url.Values{
  		"client_id":             {os.Getenv("AZURE_CLIENT_ID")},
  		"grant_type":            {"client_credentials"},
  		"scope":                 {"api://<APP_ID>/.default"},
  		"client_assertion_type": {"urn:ietf:params:oauth:client-assertion-type:jwt-bearer"},
  		"client_assertion":      {strings.TrimSpace(string(federatedToken))},
  	}
  	tokenURL := "https://login.microsoftonline.com/" + os.Getenv("AZURE_TENANT_ID") + "/oauth2/v2.0/token"
  	req, err := http.NewRequestWithContext(ctx, http.MethodPost, tokenURL, strings.NewReader(form.Encode()))
  	if err != nil {
  		return "", err
  	}
  	req.Header.Set("content-type", "application/x-www-form-urlencoded")
  	resp, err := http.DefaultClient.Do(req)
  	if err != nil {
  		return "", err
  	}
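  	defer resp.Body.Close()
  	// Without this check, an Entra error body decodes to an empty token.
  	if resp.StatusCode != http.StatusOK {
  		return "", fmt.Errorf("entra token request failed: %s", resp.Status)
  	}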
  	var body struct {
  		AccessToken string `json:"access_token"`
  	}
  	if err := json.NewDecoder(resp.Body).Decode(&body); err != nil {
  		return "", err
  	}
  	return body.AccessToken, nil
  }

  func main() {
  	client := anthropic.NewClient(
  		option.WithFederationTokenProvider(option.IdentityTokenFunc(fetchEntraTokenViaFederation), option.FederationOptions{
  			FederationRuleID: os.Getenv("ANTHROPIC_FEDERATION_RULE_ID"),
  			OrganizationID:   os.Getenv("ANTHROPIC_ORGANIZATION_ID"),
  			ServiceAccountID: os.Getenv("ANTHROPIC_SERVICE_ACCOUNT_ID"),
  			WorkspaceID:      os.Getenv("ANTHROPIC_WORKSPACE_ID"),
  		}),
  	)
  	message, err := client.Messages.New(context.TODO(), anthropic.MessageNewParams{
  		Model:     anthropic.ModelClaudeOpus5_6,
  		MaxTokens: 1024,
  		Messages: []anthropic.MessageParam{
  			anthropic.NewUserMessage(anthropic.NewTextBlock("Hello from Azure")),
  		},
  	})
  	if err != nil {
  		panic(err)
  	}
  	for _, block := range message.Content {
  		if textBlock, ok := block.AsAny().(anthropic.TextBlock); ok {
  			fmt.Println(textBlock.Text)
  			break
  		}
  	}
  }
  ```

  ```java Java
  import com.anthropic.config.AuthenticationConfig;
  import com.anthropic.config.AuthenticationType;
  import com.anthropic.config.IdentityTokenConfig;
  import com.anthropic.config.InMemoryProfileConfigProvider;
  import com.anthropic.config.ProfileConfig;
  // ...
  import com.fasterxml.jackson.databind.ObjectMapper;
  import java.net.URI;
  import java.net.URLEncoder;
  import java.net.http.HttpClient;
  import java.net.http.HttpRequest;
  import java.net.http.HttpResponse;
  import java.nio.file.Files;
  import java.nio.file.Path;
  import java.util.Map;
  import java.util.stream.Collectors;
  import static java.nio.charset.StandardCharsets.UTF_8;

  void main() throws Exception {
      var form = Map.of(
              "client_id", System.getenv("AZURE_CLIENT_ID"),
              "grant_type", "client_credentials",
              "scope", "api://<APP_ID>/.default",
              "client_assertion_type", "urn:ietf:params:oauth:client-assertion-type:jwt-bearer",
              "client_assertion", Files.readString(Path.of(System.getenv("AZURE_FEDERATED_TOKEN_FILE"))))
          .entrySet().stream()
          .map(entry -> entry.getKey() + "=" + URLEncoder.encode(entry.getValue(), UTF_8))
          .collect(Collectors.joining("&"));
      var request = HttpRequest.newBuilder(URI.create(
              "https://login.microsoftonline.com/" + System.getenv("AZURE_TENANT_ID") + "/oauth2/v2.0/token"))
          .header("content-type", "application/x-www-form-urlencoded")
          .POST(HttpRequest.BodyPublishers.ofString(form))
          .build();

      // The Java SDK takes the token itself or a file path, not a function; with
      // source("value"), path(...) holds the token. The SDK sends that same token
      // at every refresh of the Anthropic access token, which fails once it has
      // expired or, if it has a jti claim, been used. For a longer-running
      // process, pass source("file") and write a new token to the file before
      // each refresh.
      var response = HttpClient.newHttpClient().send(request, HttpResponse.BodyHandlers.ofString());
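      if (response.statusCode() != 200) {
          throw new IllegalStateException("Entra token request failed: " + response.body());
      }
      String entraToken = new ObjectMapper().readTree(response.body()).get("access_token").asText();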

      AnthropicClient client = AnthropicOkHttpClient.builder()
          .configurationProvider(InMemoryProfileConfigProvider.of(ProfileConfig.builder()
              .organizationId(System.getenv("ANTHROPIC_ORGANIZATION_ID"))
              .workspaceId(System.getenv("ANTHROPIC_WORKSPACE_ID"))
              .authentication(AuthenticationConfig.builder()
                  .type(AuthenticationType.OIDC_FEDERATION)
                  .federationRuleId(System.getenv("ANTHROPIC_FEDERATION_RULE_ID"))
                  .serviceAccountId(System.getenv("ANTHROPIC_SERVICE_ACCOUNT_ID"))
                  .identityToken(IdentityTokenConfig.builder()
                      .source("value")
                      .path(entraToken)
                      .build())
                  .build())
              .build()))
          .build();

      var message = client.messages().create(MessageCreateParams.builder()
          .model(Model.CLAUDE_OPUS_5_6)
          .maxTokens(1024)
          .addUserMessage("Hello from Azure")
          .build());

      IO.println(message.content());
  }
  ```

  ```php PHP
  use Anthropic\Client;
  use Anthropic\Lib\Credentials\CredentialResult;
  use Anthropic\Lib\Credentials\IdentityTokenProvider;
  use Anthropic\Lib\Credentials\TokenCache;
  use Anthropic\Lib\Credentials\WorkloadIdentityCredentials;
  use Anthropic\Messages\Model;

  class EntraIdentityTokenViaFederation implements IdentityTokenProvider
  {
      public function getIdentityToken(): string
      {
          $ch = curl_init('https://login.microsoftonline.com/' . getenv('AZURE_TENANT_ID') . '/oauth2/v2.0/token');
          curl_setopt_array($ch, [
              CURLOPT_RETURNTRANSFER => true,
              CURLOPT_POSTFIELDS => http_build_query([
                  'client_id' => getenv('AZURE_CLIENT_ID'),
                  'grant_type' => 'client_credentials',
                  'scope' => 'api://<APP_ID>/.default',
                  'client_assertion_type' => 'urn:ietf:params:oauth:client-assertion-type:jwt-bearer',
                  'client_assertion' => file_get_contents(getenv('AZURE_FEDERATED_TOKEN_FILE')),
              ]),
          ]);
          $body = json_decode(curl_exec($ch), true);
          curl_close($ch);
          return $body['access_token'];
      }
  }

  $client = new Client(
      credentials: new CredentialResult(
          provider: new TokenCache(new WorkloadIdentityCredentials(
              identityProvider: new EntraIdentityTokenViaFederation(),
              federationRuleId: getenv('ANTHROPIC_FEDERATION_RULE_ID'),
              organizationId: getenv('ANTHROPIC_ORGANIZATION_ID'),
              serviceAccountId: getenv('ANTHROPIC_SERVICE_ACCOUNT_ID'),
              workspaceId: getenv('ANTHROPIC_WORKSPACE_ID') ?: null,
          )),
      ),
  );

  $message = $client->messages->create(
      model: Model::CLAUDE_OPUS_5_6,
      maxTokens: 1024,
      messages: [['role' => 'user', 'content' => 'Hello from Azure']],
  );
  $textBlock = array_find($message->content, static fn ($block): bool => $block instanceof \Anthropic\Messages\TextBlock);
  echo $textBlock->text, PHP_EOL;
  ```

  ```ruby Ruby
  require "anthropic"
  require "json"
  require "net/http"

  # Exchange the projected service account token for an Entra access token.
  def fetch_entra_token_via_federation
    tenant_id = ENV.fetch("AZURE_TENANT_ID")
    # Read the file on every call because Kubernetes rotates the projected token.
    federated_token = File.read(ENV.fetch("AZURE_FEDERATED_TOKEN_FILE"))
    response = Net::HTTP.post_form(
      URI("https://login.microsoftonline.com/#{tenant_id}/oauth2/v2.0/token"),
      "client_id" => ENV.fetch("AZURE_CLIENT_ID"),
      "grant_type" => "client_credentials",
      "scope" => "api://<APP_ID>/.default",
      "client_assertion_type" => "urn:ietf:params:oauth:client-assertion-type:jwt-bearer",
      "client_assertion" => federated_token
    )
    response.value # Raises unless the response status is 2xx.
    JSON.parse(response.body).fetch("access_token")
  end

  client = Anthropic::Client.new(
    credentials: Anthropic::Credentials::WorkloadIdentity.new(
      identity_token_provider: -> { fetch_entra_token_via_federation },
      federation_rule_id: ENV.fetch("ANTHROPIC_FEDERATION_RULE_ID"),
      organization_id: ENV.fetch("ANTHROPIC_ORGANIZATION_ID"),
      service_account_id: ENV.fetch("ANTHROPIC_SERVICE_ACCOUNT_ID"),
      workspace_id: ENV["ANTHROPIC_WORKSPACE_ID"]
    )
  )

  message = client.messages.create(
    model: Anthropic::Model::CLAUDE_OPUS_5_6,
    max_tokens: 1024,
    messages: [{role: "user", content: "Hello from Azure"}]
  )
  puts message.content.find { |block| block.is_a?(Anthropic::Models::TextBlock) }.text
  ```

  ```rust Rust
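  // cargo add reqwest --features form,json
  // cargo add serde --features derive
  // cargo add tokio --features fs,macros,rt-multi-thread
  // cargo add anyhow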
  use std::{env, time::Duration};

  use anthropic::{
      ClientBuilder,
      credentials::{IdentityToken, WorkloadIdentity},
      types::messages::{MessageCreateParams, MessageParam, Model},
  };
  use tokio::fs;

  const JWT_BEARER: &str = "urn:ietf:params:oauth:client-assertion-type:jwt-bearer";

  #[derive(serde::Deserialize)]
  struct TokenResponse {
      access_token: String,
  }

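  /// Exchanges the projected service account token for an Entra access token.
  async fn fetch_entra_token_via_federation() -> anyhow::Result<String> {
      // Read the file on every call because Kubernetes rotates the projected token.
      let federated_token = fs::read_to_string(env::var("AZURE_FEDERATED_TOKEN_FILE")?).await?;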
      let tenant_id = env::var("AZURE_TENANT_ID")?;
      let url = format!("https://login.microsoftonline.com/{tenant_id}/oauth2/v2.0/token");
      let response = reqwest::Client::new()
          .post(url)
          .form(&[
              ("client_id", env::var("AZURE_CLIENT_ID")?.as_str()),
              ("grant_type", "client_credentials"),
              ("scope", "api://<APP_ID>/.default"),
              ("client_assertion_type", JWT_BEARER),
              ("client_assertion", &federated_token),
          ])
          .timeout(Duration::from_secs(5))
          .send()
          .await?;
      let token: TokenResponse = response.error_for_status()?.json().await?;
      Ok(token.access_token)
  }

  #[tokio::main]
  async fn main() -> anyhow::Result<()> {
      let workload = WorkloadIdentity::builder()
          .identity_token(IdentityToken::from_fn(fetch_entra_token_via_federation))
          .federation_rule_id(env::var("ANTHROPIC_FEDERATION_RULE_ID")?)
          .organization_id(env::var("ANTHROPIC_ORGANIZATION_ID")?)
          .service_account_id(env::var("ANTHROPIC_SERVICE_ACCOUNT_ID")?)
          .workspace_id(env::var("ANTHROPIC_WORKSPACE_ID").unwrap_or_default())
          .build();
      let client = ClientBuilder::from_env().credentials(workload).build()?;

      let question = MessageParam::user("Hello from Azure");
      let params = MessageCreateParams::builder()
          .model(Model::ClaudeOpus5_6)
          .max_tokens(1024)
          .messages([question])
          .build();
      let message = client.messages().create(params).await?;
      println!("{}", message.text());
      Ok(())
  }
  ```
</CodeGroup>

### Verify the setup

From inside a labeled pod, run the sample in [Acquire and use the token on AKS](https://platform.claude.com/docs/en/manage-claude/wif-providers/azure#acquire-and-use-the-token-2). A successful exchange returns a `200` response containing an `access_token` that starts with `sk-ant-oat01-` and an `expires_in` value in seconds.

If the exchange fails with the opaque `401` `authentication_error` response (message `Authentication failed`), check the [authentication history page](https://platform.claude.com/keys/workload-identity?tab=history) in the Claude Console for the deny reason. Then decode the Entra-issued token (see [Troubleshoot a failed exchange](https://platform.claude.com/docs/en/manage-claude/wif-reference#troubleshoot-a-failed-exchange) for the command) and check the most common Azure-side causes:

* **Issuer mismatch:** The registered `issuer_url` must match the token’s `iss` claim exactly. A v2.0 token carries `https://login.microsoftonline.com/<TENANT_ID>/v2.0`. If the decoded `ver` claim is `1.0`, see [If your tokens are v1.0](https://platform.claude.com/docs/en/manage-claude/wif-providers/azure#if-your-tokens-are-v1-0).
* **Token lifetime:** If a tenant token-lifetime policy or Continuous Access Evaluation (CAE) extends the `client_credentials` token’s lifetime past 7,500 seconds, raise the issuer’s `max_jwt_lifetime_seconds` as described in [Configure Anthropic for Entra Workload Identity on AKS](https://platform.claude.com/docs/en/manage-claude/wif-providers/azure#configure-anthropic-2).
* **Audience mismatch:** The rule’s `audience` must equal the token’s `aud` exactly: the audience app registration’s client ID for the v2.0 tokens this guide configures.
* **Claim name mismatch:** A rule that matches on a claim the token does not carry never passes. A v1.0 token carries the client ID in `appid`, not `azp`. See [If your tokens are v1.0](https://platform.claude.com/docs/en/manage-claude/wif-providers/azure#if-your-tokens-are-v1-0).
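
These four checks can be run locally against a token. The following is a minimal debugging sketch, not Anthropic’s validation logic: the helper names and sample values are hypothetical, and it assumes that token lifetime is measured as `exp - iat`.

```python
import base64
import json


def decode_claims(token: str) -> dict:
    """Return a JWT's payload. Does NOT verify the signature; debugging only."""
    payload = token.split(".")[1]
    payload += "=" * (-len(payload) % 4)  # Restore the padding that JWTs strip.
    return json.loads(base64.urlsafe_b64decode(payload))


def find_mismatches(
    claims: dict,
    issuer_url: str,
    audience: str,
    rule_claim_names: list,
    max_lifetime: int = 7500,
) -> list:
    """Hypothetical helper: list the likely causes of a denied exchange."""
    problems = []
    if claims.get("iss") != issuer_url:
        problems.append(f"issuer mismatch: token iss is {claims.get('iss')}")
    # Assumption: lifetime is measured as exp - iat.
    lifetime = claims["exp"] - claims["iat"]
    if lifetime > max_lifetime:
        problems.append(f"token lifetime: {lifetime}s exceeds {max_lifetime}s")
    if claims.get("aud") != audience:
        problems.append(f"audience mismatch: token aud is {claims.get('aud')}")
    for name in rule_claim_names:
        if name not in claims:
            problems.append(f"claim name mismatch: token has no {name} claim")
    return problems


# Hypothetical v1.0 payload wrapped in an unsigned, JWT-shaped string.
sample = {
    "iss": "https://sts.windows.net/example-tenant/",
    "aud": "api://example-app",
    "appid": "example-client",
    "oid": "example-object",
    "iat": 1000,
    "exp": 4600,
}
encoded = base64.urlsafe_b64encode(json.dumps(sample).encode()).decode().rstrip("=")
token = f"header.{encoded}.signature"

# Compare the v1.0 token against an issuer and rule configured for v2.0.
problems = find_mismatches(
    decode_claims(token),
    issuer_url="https://login.microsoftonline.com/example-tenant/v2.0",
    audience="example-app",
    rule_claim_names=["oid", "azp"],
)
for problem in problems:
    print(problem)
```

The sample reports the issuer, audience, and `azp` mismatches together, a pattern that usually points to a v1.0 token presented to a v2.0 configuration.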

## If your tokens are v1.0

This guide configures the audience app registration with `api.requestedAccessTokenVersion: 2`, so every token it shows is v2.0. If you reuse an existing registration that leaves `requestedAccessTokenVersion` unset, Entra issues v1.0 tokens instead. Decode a sample token and check its `ver` claim. If it is `1.0`, four things change:

* **Issuer:** The `iss` claim is `https://sts.windows.net/<TENANT_ID>/` instead of `https://login.microsoftonline.com/<TENANT_ID>/v2.0`. Register the issuer URL exactly as your token’s `iss` claim carries it. The two URLs share the same JWKS, so discovery mode works for either.
* **Wizard selector:** Select **v1 (sts.windows.net)** in the **Connect workload** wizard’s **Token issuer** selector instead of **v2.0 (login.microsoftonline.com)**.
* **Audience:** The `aud` claim is the identifier URI you requested (for example, `api://<APP_ID>`), not the registration’s client ID. This is the value you passed as `resource`, or the `scope` value without its `/.default` suffix. Set the federation rule’s `audience` to the exact `aud` value from your decoded token.
* **Client ID claim:** The calling identity’s client ID appears in `appid`, not `azp`. The two claims never appear in the same token, so a rule that matches on `azp` never passes against a v1.0 token.

The `oid`, `sub`, and `tid` claims carry the same values in both versions, so the rest of this guide applies unchanged.
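
The version-dependent values can be derived from a decoded token. This is a minimal sketch in which the function name, the returned keys `token_issuer_option` and `client_id_claim`, and the sample claims are hypothetical.

```python
def settings_for_token(claims: dict) -> dict:
    """Hypothetical helper: map decoded Entra claims to configuration values."""
    tenant = claims["tid"]
    if claims["ver"] == "1.0":
        expected_issuer = f"https://sts.windows.net/{tenant}/"
        wizard_option = "v1 (sts.windows.net)"
        client_id_claim = "appid"
    elif claims["ver"] == "2.0":
        expected_issuer = f"https://login.microsoftonline.com/{tenant}/v2.0"
        wizard_option = "v2.0 (login.microsoftonline.com)"
        client_id_claim = "azp"
    else:
        raise ValueError(f"unexpected token version: {claims['ver']}")

    # Flag tokens whose issuer does not follow the pattern for their version.
    if claims["iss"] != expected_issuer:
        raise ValueError(f"unexpected issuer: {claims['iss']}")

    return {
        "issuer_url": claims["iss"],  # Copied verbatim, including any trailing slash.
        "audience": claims["aud"],  # Copied verbatim from the token.
        "token_issuer_option": wizard_option,
        "client_id_claim": client_id_claim,
    }


# Hypothetical decoded v1.0 token.
v1_claims = {
    "ver": "1.0",
    "tid": "example-tenant",
    "iss": "https://sts.windows.net/example-tenant/",
    "aud": "api://example-app",
}
settings = settings_for_token(v1_claims)
print(settings)
```

Copying `iss` and `aud` from the token instead of typing them avoids near misses such as a dropped trailing slash on the v1.0 issuer.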

## Scope your rule

A federation rule can match the token’s subject with `subject_prefix` in addition to (or instead of) the `claims` map. See [Rule matching semantics](https://platform.claude.com/docs/en/manage-claude/wif-reference#rule-matching-semantics) for how the fields combine. Entra `sub` values for these identities are fixed-length canonical GUIDs, so a `subject_prefix` containing the full 36-character object ID matches only that subject. This is a property of Entra’s subject format, not of `subject_prefix` in general.
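
The following sketch shows why the fixed length matters. `subject_prefix` is an exact match against `sub`, and a trailing `*` makes it a prefix match. All subject values are hypothetical.

```python
def matching_subjects(subject_prefix: str, subjects: list) -> list:
    """Exact match, or a prefix match when subject_prefix ends in *."""
    if subject_prefix.endswith("*"):
        return [sub for sub in subjects if sub.startswith(subject_prefix[:-1])]
    return [sub for sub in subjects if sub == subject_prefix]


# Hypothetical Entra object IDs: always 36 characters.
guids = [
    "11111111-2222-3333-4444-555555555555",
    "11111111-9999-8888-7777-666666666666",
]
full_match = matching_subjects(guids[0] + "*", guids)  # Only the first identity.
partial_match = matching_subjects("11111111-*", guids)  # Both identities.

# Hypothetical variable-length subjects: a complete subject can prefix a longer one.
names = ["workload:worker", "workload:worker-admin"]
name_match = matching_subjects("workload:worker*", names)  # Both subjects.

print(full_match, partial_match, name_match, sep="\n")
```

Two distinct strings of the same length cannot be prefixes of each other, so the full object ID behaves like an exact match even with a trailing `*`.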

<Warning>
  Every identity in your tenant can request a token for the registered audience, so `audience` and `tid` alone do not identify a specific workload. A rule that omits an `oid` (or `azp`/`appid`) match, or that uses a wildcard or partial-GUID `subject_prefix`, authorizes every managed identity and service principal in the tenant.
</Warning>
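
To illustrate the risk, this sketch evaluates two rules against two workloads in the same tenant. It assumes a simplified matcher in which `audience` and every `claims` entry must equal the token’s value; the matcher and all identifiers are hypothetical.

```python
def rule_passes(match: dict, token: dict) -> bool:
    """Assumption: audience and every listed claim must match exactly."""
    if token.get("aud") != match["audience"]:
        return False
    return all(token.get(name) == value for name, value in match["claims"].items())


# Two hypothetical identities that share a tenant and an audience.
tokens = {
    "intended": {"aud": "example-app", "tid": "example-tenant", "oid": "object-a"},
    "unrelated": {"aud": "example-app", "tid": "example-tenant", "oid": "object-b"},
}

broad_rule = {"audience": "example-app", "claims": {"tid": "example-tenant"}}
narrow_rule = {
    "audience": "example-app",
    "claims": {"tid": "example-tenant", "oid": "object-a"},
}

broad_allows = [name for name, t in tokens.items() if rule_passes(broad_rule, t)]
narrow_allows = [name for name, t in tokens.items() if rule_passes(narrow_rule, t)]
print(broad_allows)  # ['intended', 'unrelated']
print(narrow_allows)  # ['intended']
```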

Lock the rule’s `match` block to the narrowest scope that fits your use case:

* **Match `oid` as an exact value:** Set `claims.oid` to the managed identity’s full object ID. A `subject_prefix` set to that full object ID is equivalent (the Console wizard sets both). Never use a wildcard or partial-GUID `subject_prefix`, which matches more identities than you intend.
* **Pin `tid` as defense in depth:** The issuer URL already pins your tenant, but adding `claims.tid` guards against configuration drift if the issuer record is later edited.
* **Pin the audience:** Set `audience` to the exact `aud` value from your decoded token so the rule rejects tokens issued for other applications.
* **Use a separate rule for each managed identity:** One rule per identity lets you revoke a single workload’s access without affecting the others.
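
These recommendations can be combined into a small generator that emits one `match` block per identity and rejects partial GUIDs. This is a sketch that uses only the fields named in this section; the helper names, workload names, and IDs are hypothetical, and it does not call the API.

```python
import json
import uuid


def require_guid(value: str) -> str:
    """Accept only a full, hyphenated 36-character GUID."""
    # uuid.UUID raises ValueError for wildcards and partial GUIDs.
    if str(uuid.UUID(value)) != value.lower():
        raise ValueError(f"not a canonical GUID: {value}")
    return value


def build_match(object_id: str, tenant_id: str, audience: str) -> dict:
    """Hypothetical helper: build a narrowly scoped match block for one identity."""
    object_id = require_guid(object_id)
    return {
        "subject_prefix": object_id,  # Full object ID, never a fragment.
        "audience": audience,  # Exact aud value from a decoded token.
        "claims": {"oid": object_id, "tid": require_guid(tenant_id)},
    }


# Hypothetical values; replace them with your own.
TENANT_ID = "aaaaaaaa-bbbb-cccc-dddd-eeeeeeeeeeee"
AUDIENCE = "12345678-1234-1234-1234-123456789abc"
identities = {
    "ingest-worker": "11111111-2222-3333-4444-555555555555",
    "report-job": "66666666-7777-8888-9999-000000000000",
}

# One match block per identity, so each rule can be revoked on its own.
matches = {
    name: build_match(object_id, TENANT_ID, AUDIENCE)
    for name, object_id in identities.items()
}
print(json.dumps(matches, indent=2))
```

The sketch does not validate `audience` as a GUID because v1.0 tokens carry an identifier URI in `aud`.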

## Next steps

* Review the full configuration model in [Workload Identity Federation](https://platform.claude.com/docs/en/manage-claude/workload-identity-federation).
* For AWS, Google Cloud, GitHub Actions, and Kubernetes, see [Identity providers](https://platform.claude.com/docs/en/manage-claude/workload-identity-federation#identity-providers).
* For environment variables, profile files, and credential precedence, see the [WIF reference](https://platform.claude.com/docs/en/manage-claude/wif-reference).