---
title: Use WIF with Okta
url: https://platform.claude.com/docs/en/manage-claude/wif-providers/okta
description: Federate Okta service application identities to the Claude API with Workload Identity Federation.
---

Okta can act as a workload identity provider by issuing OIDC access tokens to a **service application** through the OAuth 2.0 `client_credentials` grant. Your workload authenticates to Okta (typically with `private_key_jwt`, so you store no shared secret) and receives a signed JSON Web Token (JWT). It then exchanges that JWT with Anthropic for a short-lived access token.

The Okta authorization server’s issuer URL takes the form `https://<your-domain>.okta.com/oauth2/<auth-server-id>`. If you use the built-in default server, the path is `/oauth2/default`.

<Note>
  You must use an Okta **custom authorization server** (including the `default` one). External parties cannot validate tokens that the Okta org authorization server issues directly, because Okta does not publish signing keys for them. The org authorization server’s token endpoint is `/oauth2/v1/token`, with no authorization server ID in the path.
</Note>
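
As a minimal sketch of this distinction, the following check accepts only issuer URLs with an `/oauth2/<auth-server-id>` path and derives the token endpoint from them. The `okta_token_endpoint` helper is hypothetical, and it checks only the shape of the URL, not whether the server exists.

```python
import re
from urllib.parse import urlsplit


# Hypothetical helper: not part of any Okta or Anthropic SDK.
def okta_token_endpoint(issuer_url: str) -> str:
    """Return the token endpoint for a custom authorization server issuer URL."""
    parts = urlsplit(issuer_url)
    match = re.fullmatch(r"/oauth2/([^/]+)", parts.path)
    # Org authorization server URLs have no server ID, so "v1" in that slot is rejected.
    if parts.scheme != "https" or match is None or match.group(1) == "v1":
        raise ValueError(f"not a custom authorization server issuer: {issuer_url}")
    return f"{issuer_url}/v1/token"


print(okta_token_endpoint("https://acme.okta.com/oauth2/default"))
# prints https://acme.okta.com/oauth2/default/v1/token
```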

This page shows one way to configure and authenticate to Okta. Make sure your configuration and authentication mechanisms follow your company’s guidance and security practices.

## Prerequisites

* Familiarity with [Workload Identity Federation (WIF) concepts](https://platform.claude.com/docs/en/manage-claude/workload-identity-federation#concepts): service accounts, federation issuers, and federation rules.
* An Okta organization with API Access Management enabled (required for custom authorization servers).
* Permission to create service accounts, federation issuers, and federation rules in the Claude Console for your Anthropic organization.
* A workload that can request a token from your Okta custom authorization server’s `/v1/token` endpoint and reach `api.anthropic.com`.

## Configure Okta

At a high level you need to:

1. Create an Okta service application.
2. Configure your default authorization server (or create a new custom authorization server) with an audience, a scope, an access policy, and any custom claims you want to match on.

The exact navigation depends on your Okta org configuration and admin console version. The following numbered steps walk through one common path:

1. **Create a service app integration.** In the Okta Admin Console, create a new app integration of type **API Services** (OIDC, machine-to-machine). Note the generated **Client ID**.
2. **Configure client authentication.** For a setup with no shared secret, select **Public key / Private key** (`private_key_jwt`) and register your workload’s public JSON Web Key (JWK). Alternatively, use a client secret if your environment can store one securely. The token requests on this page do not send a Demonstrating Proof of Possession (DPoP) proof, so you might need to disable the DPoP requirement on the application to run them. Make sure your production setup meets your organization’s security requirements.
3. **Set the audience.** On your custom authorization server, set the audience to `https://api.anthropic.com` so issued access tokens carry that `aud` claim. Anthropic validates `aud` against this fixed value.
4. **Grant a scope.** On your custom authorization server, ensure at least one scope exists that the service app can request (for example, `anthropic.access`). Okta rejects `client_credentials` requests that do not include a granted scope.
5. **Create an access policy.** On your custom authorization server, create an access policy with at least one rule that allows your service app to request the scope you granted in step 4.
6. **(Optional) Add custom claims.** If you want to match on something other than the client ID, add a claim to the access token in your authorization server’s **Claims** tab.
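
Step 2 asks for a public JWK. The following sketch builds one from an RSA private key in PEM format, assuming the `openssl` CLI is installed and the key uses the common public exponent 65537. The function names and the `kid` value are hypothetical, and your key management tooling might already export a JWK for you.

```python
import base64
import subprocess


def b64url_uint(value: int) -> str:
    """Encode a positive integer as unpadded, big-endian base64url."""
    raw = value.to_bytes((value.bit_length() + 7) // 8, "big")
    return base64.urlsafe_b64encode(raw).rstrip(b"=").decode("ascii")


# Hypothetical helper. Assumption: the key's public exponent is 65537.
def rsa_public_jwk(modulus_hex: str, kid: str, exponent: int = 65537) -> dict:
    return {
        "kty": "RSA",
        "use": "sig",
        "alg": "RS256",
        "kid": kid,
        "n": b64url_uint(int(modulus_hex, 16)),
        "e": b64url_uint(exponent),
    }


# Hypothetical helper. Assumption: openssl is on PATH and the key is unencrypted.
def jwk_from_pem(key_path: str, kid: str) -> dict:
    output = subprocess.run(
        ["openssl", "rsa", "-in", key_path, "-noout", "-modulus"],
        capture_output=True,
        text=True,
        check=True,
    ).stdout
    # openssl prints the modulus as "Modulus=<hex>".
    return rsa_public_jwk(output.strip().removeprefix("Modulus="), kid)
```

The result contains only public key material (`n` and `e`), so the private key never leaves the workload.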

For a service app using `client_credentials`, Okta sets the `sub` claim of the issued access token to the application’s **Client ID**, and `iss` to the authorization server’s issuer URL.
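
To confirm that an issued token carries the values you expect, you can decode its payload locally. This sketch compares `sub`, `iss`, and `aud` with your configuration. It does not verify the signature, so treat it as a debugging aid only. Both function names are hypothetical.

```python
import base64
import json

EXPECTED_AUDIENCE = "https://api.anthropic.com"


# Hypothetical helper. It does NOT verify the token's signature.
def decode_claims(token: str) -> dict:
    payload = token.split(".")[1]
    payload += "=" * (-len(payload) % 4)  # Restore the stripped base64 padding.
    return json.loads(base64.urlsafe_b64decode(payload))


# Hypothetical helper: lists the claims that differ from your configuration.
def claim_mismatches(token: str, client_id: str, issuer_url: str) -> list[str]:
    claims = decode_claims(token)
    aud = claims.get("aud")
    # A JWT aud claim can be a single string or an array of strings.
    audiences = aud if isinstance(aud, list) else [aud]
    mismatches = []
    if claims.get("sub") != client_id:
        mismatches.append("sub")
    if claims.get("iss") != issuer_url:
        mismatches.append("iss")
    if EXPECTED_AUDIENCE not in audiences:
        mismatches.append("aud")
    return mismatches
```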

## Configure Anthropic

In the Claude Console, go to the [Workload identity](https://platform.claude.com/keys/workload-identity) page (`platform.claude.com/keys/workload-identity`), click **Connect workload**, and select **Custom OIDC**. The wizard walks you through registering the issuer, creating a service account, and creating a federation rule.

Use the following values whether you enter them in the wizard or send them to the [Admin API](https://platform.claude.com/docs/en/manage-claude/wif-admin-api):

**Federation issuer:** Use your Okta custom authorization server URL and discovery mode. Anthropic reads Okta’s `.well-known/openid-configuration` discovery document and fetches the JWKS from the `jwks_uri` it advertises.

```json
{
  "name": "okta-prod",
  "issuer_url": "https://acme.okta.com/oauth2/aus1a2b3c4d5e6f7g8h9",
  "jwks": { "type": "discovery" }
}
```
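
Before you register the issuer, you can walk the same discovery path yourself. The following sketch fetches the discovery document, checks that its `issuer` matches your `issuer_url`, and lists the key IDs at `jwks_uri`. It approximates the lookup for troubleshooting and is not Anthropic’s implementation. The function names are hypothetical.

```python
import json
from typing import Callable
from urllib.request import urlopen


def fetch_json(url: str) -> dict:
    with urlopen(url, timeout=10) as response:
        return json.load(response)


# Hypothetical helper: follows discovery to the JWKS and returns its key IDs.
def signing_key_ids(
    issuer_url: str, fetch: Callable[[str], dict] = fetch_json
) -> list[str]:
    discovery = fetch(f"{issuer_url}/.well-known/openid-configuration")
    # OpenID Connect Discovery requires this value to equal the issuer URL exactly.
    if discovery.get("issuer") != issuer_url:
        raise ValueError(f"issuer mismatch: {discovery.get('issuer')!r}")
    jwks = fetch(discovery["jwks_uri"])
    return [key["kid"] for key in jwks["keys"]]
```

The `kid` in your Okta access token’s header should appear in the returned list.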

**Federation rule:** Match on the Okta `sub` claim, which is the service app’s Client ID. If you defined custom claims in Okta, you can match on those instead with the `claims` map or a Common Expression Language (CEL) `condition`.

```json
{
  "name": "okta-pipeline",
  "issuer_id": "fdis_...",
  "match": {
    "subject_prefix": "0oa1b2c3d4e5f6g7h8i9",
    "audience": "https://api.anthropic.com"
  },
  "target": { "type": "service_account", "service_account_id": "svac_..." },
  "workspace_id": "wrkspc_...",
  "oauth_scope": "workspace:developer",
  "token_lifetime_seconds": 600
}
```
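
As a sketch of matching on a custom claim, the following snippet builds a variant of this rule that also requires a `team` claim. The claim name and value are hypothetical, and the snippet assumes the `claims` map sits inside `match` and maps claim names to exact string values. Check [Rule matching semantics](https://platform.claude.com/docs/en/manage-claude/wif-reference#rule-matching-semantics) for the authoritative shape.

```python
import json

rule = {
    "name": "okta-pipeline",
    "issuer_id": "fdis_...",
    "match": {
        "subject_prefix": "0oa1b2c3d4e5f6g7h8i9",
        "audience": "https://api.anthropic.com",
        # Assumption: claims maps claim names to exact values.
        # "team" is a hypothetical claim added in Okta's Claims tab.
        "claims": {"team": "data-platform"},
    },
    "target": {"type": "service_account", "service_account_id": "svac_..."},
    "workspace_id": "wrkspc_...",
    "oauth_scope": "workspace:developer",
    "token_lifetime_seconds": 600,
}

print(json.dumps(rule, indent=2))
```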

## Acquire a token and call the Claude API

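Platform-native providers (AWS, Google Cloud, Kubernetes) make a token available inside the workload’s runtime, through a projected file or local metadata endpoint. Okta does not. Your workload must call Okta’s token endpoint to obtain a JWT, then pass that JWT to the SDK as the identity token.

The examples read your authorization server’s issuer URL from `OKTA_ISSUER` (the cURL example hardcodes it). You supply the signed RFC 7523 client assertion, either in `SIGNED_CLIENT_ASSERTION` or through a placeholder function such as `build_signed_client_assertion` that you implement.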

<CodeGroup>
  ```bash cURL
  # 1. Request an access token from Okta (client_credentials with private_key_jwt).
  OKTA_JWT=$(curl -sS "https://acme.okta.com/oauth2/aus1a2b3c4d5e6f7g8h9/v1/token" \
    -d grant_type=client_credentials \
    -d scope=anthropic.access \
    -d client_assertion_type=urn:ietf:params:oauth:client-assertion-type:jwt-bearer \
    --data-urlencode client_assertion="$SIGNED_CLIENT_ASSERTION" \
    | jq -r .access_token)

  # 2. Exchange the Okta JWT for an Anthropic access token.
  ACCESS_TOKEN=$(curl -sS https://api.anthropic.com/v1/oauth/token \
    -H "content-type: application/json" \
    -d @- <<JSON | jq -r .access_token
  {
    "grant_type": "urn:ietf:params:oauth:grant-type:jwt-bearer",
    "assertion": "$OKTA_JWT",
    "federation_rule_id": "$ANTHROPIC_FEDERATION_RULE_ID",
    "organization_id": "$ANTHROPIC_ORGANIZATION_ID",
    "service_account_id": "$ANTHROPIC_SERVICE_ACCOUNT_ID",
    "workspace_id": "$ANTHROPIC_WORKSPACE_ID"
  }
  JSON
  )

  # 3. Call the Claude API.
  curl https://api.anthropic.com/v1/messages \
    -H "authorization: Bearer $ACCESS_TOKEN" \
    -H "anthropic-version: 2026-10-21" \
    -H "content-type: application/json" \
    -d '{
      "model": "claude-opus-5-6",
      "max_tokens": 1024,
      "messages": [{"role": "user", "content": "Hello, Claude"}]
    }'
  ```

  ```bash CLI
  # 1. Request an access token from Okta and write it to a temp file.
  export ANTHROPIC_IDENTITY_TOKEN_FILE=$(mktemp)
  curl -sS "$OKTA_ISSUER/v1/token" \
    -d grant_type=client_credentials \
    -d scope=anthropic.access \
    -d client_assertion_type=urn:ietf:params:oauth:client-assertion-type:jwt-bearer \
    --data-urlencode client_assertion="$SIGNED_CLIENT_ASSERTION" \
    | jq -r .access_token > "$ANTHROPIC_IDENTITY_TOKEN_FILE"

  # 2. Call the Claude API. The CLI reads ANTHROPIC_FEDERATION_RULE_ID,
  # ANTHROPIC_ORGANIZATION_ID, ANTHROPIC_SERVICE_ACCOUNT_ID, and
  # ANTHROPIC_IDENTITY_TOKEN_FILE and performs the exchange.
  # For a rule enabled for all workspaces or more than one, set ANTHROPIC_PROFILE
  # to a federation profile that sets workspace_id.
  ant messages create \
    --model claude-opus-5-6 \
    --max-tokens 1024 \
    --message '{role: user, content: "Hello, Claude"}'
  ```

  ```python Python
  import os
  import httpx2
  import anthropic
  from anthropic import WorkloadIdentityCredentials


  def fetch_okta_token() -> str:
      response = httpx2.post(
          f"{os.environ['OKTA_ISSUER']}/v1/token",
          data={
              "grant_type": "client_credentials",
              "scope": "anthropic.access",
              "client_assertion_type": "urn:ietf:params:oauth:client-assertion-type:jwt-bearer",
              # Build the RFC 7523 client_assertion JWT signed with your Okta app's private key
              "client_assertion": build_signed_client_assertion(),
          },
      )
      response.raise_for_status()
      return response.json()["access_token"]


  client = anthropic.Anthropic(
      credentials=WorkloadIdentityCredentials(
          identity_token_provider=fetch_okta_token,
          federation_rule_id=os.environ["ANTHROPIC_FEDERATION_RULE_ID"],
          organization_id=os.environ["ANTHROPIC_ORGANIZATION_ID"],
          service_account_id=os.environ["ANTHROPIC_SERVICE_ACCOUNT_ID"],
          workspace_id=os.environ.get("ANTHROPIC_WORKSPACE_ID"),
      ),
  )

  message = client.messages.create(
      model="claude-opus-5-6",
      max_tokens=1024,
      messages=[{"role": "user", "content": "Hello, Claude"}],
  )
  print(next(block.text for block in message.content if block.type == "text"))
  ```

  ```typescript TypeScript
  import Anthropic from "@anthropic-ai/sdk";
  import { oidcFederationProvider } from "@anthropic-ai/sdk/lib/credentials/oidc-federation";

  async function fetchOktaToken(): Promise<string> {
    const response = await fetch(`${process.env.OKTA_ISSUER}/v1/token`, {
      method: "POST",
      headers: { "content-type": "application/x-www-form-urlencoded" },
      body: new URLSearchParams({
        grant_type: "client_credentials",
        scope: "anthropic.access",
        client_assertion_type: "urn:ietf:params:oauth:client-assertion-type:jwt-bearer",
        // Build the RFC 7523 client_assertion JWT signed with your Okta app's private key
        client_assertion: buildSignedClientAssertion()
      })
    });
    if (!response.ok) {
      throw new Error(`Okta token request failed with status ${response.status}`);
    }
    const body = (await response.json()) as { access_token: string };
    return body.access_token;
  }

  const client = new Anthropic({
    credentials: oidcFederationProvider({
      identityTokenProvider: fetchOktaToken,
      federationRuleId: process.env.ANTHROPIC_FEDERATION_RULE_ID!,
      organizationId: process.env.ANTHROPIC_ORGANIZATION_ID!,
      serviceAccountId: process.env.ANTHROPIC_SERVICE_ACCOUNT_ID,
      workspaceId: process.env.ANTHROPIC_WORKSPACE_ID,
      baseURL: "https://api.anthropic.com",
      fetch
    })
  });

  const message = await client.messages.create({
    model: "claude-opus-5-6",
    max_tokens: 1024,
    messages: [{ role: "user", content: "Hello, Claude" }]
  });
  for (const block of message.content) {
    if (block.type === "text") {
      console.log(block.text);
    }
  }
  ```

  ```csharp C#
  using System.Text.Json;
  using Anthropic.Credentials;
  // ...

  var credentials = new WorkloadIdentityCredentials(new WorkloadIdentityOptions
  {
      FederationRuleId = Environment.GetEnvironmentVariable("ANTHROPIC_FEDERATION_RULE_ID")!,
      OrganizationId = Environment.GetEnvironmentVariable("ANTHROPIC_ORGANIZATION_ID"),
      ServiceAccountId = Environment.GetEnvironmentVariable("ANTHROPIC_SERVICE_ACCOUNT_ID"),
      WorkspaceId = Environment.GetEnvironmentVariable("ANTHROPIC_WORKSPACE_ID"),
      IdentityTokenProvider = new OktaTokenProvider(),
  });
  using var client = new AnthropicClient(new ClientOptions { Credentials = credentials });

  var message = await client.Messages.Create(new()
  {
      Model = Model.ClaudeOpus5_6,
      MaxTokens = 1024,
      Messages = [new UserMessageParam { Content = "Hello, Claude" }],
  });
  foreach (var block in message.Content)
  {
      if (block.Value is TextBlock textBlock)
      {
          Console.WriteLine(textBlock.Text);
      }
  }

  class OktaTokenProvider : IIdentityTokenProvider
  {
      private static readonly HttpClient Http = new();

      public async Task<string> GetIdentityTokenAsync(CancellationToken ct = default)
      {
          var form = new FormUrlEncodedContent(new Dictionary<string, string>
          {
              ["grant_type"] = "client_credentials",
              ["scope"] = "anthropic.access",
              ["client_assertion_type"] = "urn:ietf:params:oauth:client-assertion-type:jwt-bearer",
              // Build the RFC 7523 client_assertion JWT signed with your Okta app's private key
              ["client_assertion"] = BuildSignedClientAssertion(),
          });
          var response = await Http.PostAsync(
              $"{Environment.GetEnvironmentVariable("OKTA_ISSUER")}/v1/token", form, ct);
          response.EnsureSuccessStatusCode();
          using var json = await JsonDocument.ParseAsync(
              await response.Content.ReadAsStreamAsync(ct), default, ct);
          return json.RootElement.GetProperty("access_token").GetString()!;
      }
  }
  ```

  ```go Go
  package main

  import (
  	"context"
  	"encoding/json"
  	"fmt"
  	"net/http"
  	"net/url"
  	"os"
  	"strings"

  	"github.com/anthropics/anthropic-sdk-go/v2"
  	"github.com/anthropics/anthropic-sdk-go/v2/option"
  )

  func fetchOktaToken(ctx context.Context) (string, error) {
  	form := url.Values{
  		"grant_type":            {"client_credentials"},
  		"scope":                 {"anthropic.access"},
  		"client_assertion_type": {"urn:ietf:params:oauth:client-assertion-type:jwt-bearer"},
  		// Build the RFC 7523 client_assertion JWT signed with your Okta app's private key
  		"client_assertion": {buildSignedClientAssertion()},
  	}
  	req, err := http.NewRequestWithContext(ctx, http.MethodPost,
  		os.Getenv("OKTA_ISSUER")+"/v1/token", strings.NewReader(form.Encode()))
  	if err != nil {
  		return "", err
  	}
  	req.Header.Set("content-type", "application/x-www-form-urlencoded")
  	resp, err := http.DefaultClient.Do(req)
  	if err != nil {
  		return "", err
  	}
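  	defer resp.Body.Close()
  	if resp.StatusCode != http.StatusOK {
  		return "", fmt.Errorf("okta token request failed: %s", resp.Status)
  	}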
  	var body struct {
  		AccessToken string `json:"access_token"`
  	}
  	if err := json.NewDecoder(resp.Body).Decode(&body); err != nil {
  		return "", err
  	}
  	return body.AccessToken, nil
  }

  func main() {
  	client := anthropic.NewClient(
  		option.WithFederationTokenProvider(option.IdentityTokenFunc(fetchOktaToken), option.FederationOptions{
  			FederationRuleID: os.Getenv("ANTHROPIC_FEDERATION_RULE_ID"),
  			OrganizationID:   os.Getenv("ANTHROPIC_ORGANIZATION_ID"),
  			ServiceAccountID: os.Getenv("ANTHROPIC_SERVICE_ACCOUNT_ID"),
  			WorkspaceID:      os.Getenv("ANTHROPIC_WORKSPACE_ID"),
  		}),
  	)
  	message, err := client.Messages.New(context.TODO(), anthropic.MessageNewParams{
  		Model:     anthropic.ModelClaudeOpus5_6,
  		MaxTokens: 1024,
  		Messages: []anthropic.MessageParam{
  			anthropic.NewUserMessage(anthropic.NewTextBlock("Hello, Claude")),
  		},
  	})
  	if err != nil {
  		panic(err)
  	}
  	for _, block := range message.Content {
  		if textBlock, ok := block.AsAny().(anthropic.TextBlock); ok {
  			fmt.Println(textBlock.Text)
  			break
  		}
  	}
  }
  ```

  ```java Java
  import com.anthropic.config.AuthenticationConfig;
  import com.anthropic.config.AuthenticationType;
  import com.anthropic.config.IdentityTokenConfig;
  import com.anthropic.config.InMemoryProfileConfigProvider;
  import com.anthropic.config.ProfileConfig;
  // ...
  import com.fasterxml.jackson.databind.ObjectMapper;
  import java.net.URI;
  import java.net.URLEncoder;
  import java.net.http.HttpClient;
  import java.net.http.HttpRequest;
  import java.net.http.HttpResponse;
  import java.util.Map;
  import java.util.stream.Collectors;
  import static java.nio.charset.StandardCharsets.UTF_8;

  void main() throws Exception {
      var form = Map.of(
              "grant_type", "client_credentials",
              "scope", "anthropic.access",
              "client_assertion_type", "urn:ietf:params:oauth:client-assertion-type:jwt-bearer",
              // Build the RFC 7523 client_assertion JWT signed with your Okta app's private key
              "client_assertion", buildSignedClientAssertion())
          .entrySet().stream()
          .map(entry -> entry.getKey() + "=" + URLEncoder.encode(entry.getValue(), UTF_8))
          .collect(Collectors.joining("&"));
      var request = HttpRequest.newBuilder(URI.create(System.getenv("OKTA_ISSUER") + "/v1/token"))
          .header("content-type", "application/x-www-form-urlencoded")
          .POST(HttpRequest.BodyPublishers.ofString(form))
          .build();

      // The Java SDK takes the token itself or a file path, not a function; with
      // source("value"), path(...) holds the token. The SDK sends that same token
      // at every refresh of the Anthropic access token, which fails once it has
      // expired or, if it has a jti claim, been used. For a longer-running
      // process, pass source("file") and write a new token to the file before
      // each refresh.
      var response = HttpClient.newHttpClient().send(request, HttpResponse.BodyHandlers.ofString());
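      if (response.statusCode() != 200) {
          throw new IllegalStateException("Okta token request failed with status " + response.statusCode());
      }
      String oktaToken = new ObjectMapper().readTree(response.body()).get("access_token").asText();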

      AnthropicClient client = AnthropicOkHttpClient.builder()
          .configurationProvider(InMemoryProfileConfigProvider.of(ProfileConfig.builder()
              .organizationId(System.getenv("ANTHROPIC_ORGANIZATION_ID"))
              .workspaceId(System.getenv("ANTHROPIC_WORKSPACE_ID"))
              .authentication(AuthenticationConfig.builder()
                  .type(AuthenticationType.OIDC_FEDERATION)
                  .federationRuleId(System.getenv("ANTHROPIC_FEDERATION_RULE_ID"))
                  .serviceAccountId(System.getenv("ANTHROPIC_SERVICE_ACCOUNT_ID"))
                  .identityToken(IdentityTokenConfig.builder()
                      .source("value")
                      .path(oktaToken)
                      .build())
                  .build())
              .build()))
          .build();

      var message = client.messages().create(MessageCreateParams.builder()
          .model(Model.CLAUDE_OPUS_5_6)
          .maxTokens(1024)
          .addUserMessage("Hello, Claude")
          .build());

      IO.println(message.content());
  }
  ```

  ```php PHP
  use Anthropic\Client;
  use Anthropic\Lib\Credentials\CredentialResult;
  use Anthropic\Lib\Credentials\IdentityTokenProvider;
  use Anthropic\Lib\Credentials\TokenCache;
  use Anthropic\Lib\Credentials\WorkloadIdentityCredentials;

  class OktaIdentityToken implements IdentityTokenProvider
  {
      public function getIdentityToken(): string
      {
          $ch = curl_init(getenv('OKTA_ISSUER') . '/v1/token');
          curl_setopt_array($ch, [
              CURLOPT_RETURNTRANSFER => true,
              CURLOPT_POSTFIELDS => http_build_query([
                  'grant_type' => 'client_credentials',
                  'scope' => 'anthropic.access',
                  'client_assertion_type' => 'urn:ietf:params:oauth:client-assertion-type:jwt-bearer',
                  // Build the RFC 7523 client_assertion JWT signed with your Okta app's private key
                  'client_assertion' => buildSignedClientAssertion(),
              ]),
          ]);
          $body = json_decode(curl_exec($ch), true);
          curl_close($ch);
          return $body['access_token'];
      }
  }

  $client = new Client(
      credentials: new CredentialResult(
          provider: new TokenCache(new WorkloadIdentityCredentials(
              identityProvider: new OktaIdentityToken(),
              federationRuleId: getenv('ANTHROPIC_FEDERATION_RULE_ID'),
              organizationId: getenv('ANTHROPIC_ORGANIZATION_ID'),
              serviceAccountId: getenv('ANTHROPIC_SERVICE_ACCOUNT_ID'),
              workspaceId: getenv('ANTHROPIC_WORKSPACE_ID') ?: null,
          )),
      ),
  );

  $message = $client->messages->create(
      model: 'claude-opus-5-6',
      maxTokens: 1024,
      messages: [['role' => 'user', 'content' => 'Hello, Claude']],
  );
  echo array_find($message->content, static fn ($block): bool => $block->type === 'text')->text, PHP_EOL;
  ```

  ```ruby Ruby
  require "anthropic"
  require "json"
  require "net/http"

  def fetch_okta_token
    uri = URI("#{ENV.fetch('OKTA_ISSUER')}/v1/token")
    response = Net::HTTP.post_form(
      uri,
      "grant_type" => "client_credentials",
      "scope" => "anthropic.access",
      "client_assertion_type" => "urn:ietf:params:oauth:client-assertion-type:jwt-bearer",
      # Build the RFC 7523 client_assertion JWT signed with your Okta app's private key
      "client_assertion" => build_signed_client_assertion
    )
    response.value # Raises an error unless the response status is 2xx
    JSON.parse(response.body).fetch("access_token")
  end

  client = Anthropic::Client.new(
    credentials: Anthropic::Credentials::WorkloadIdentity.new(
      identity_token_provider: -> { fetch_okta_token },
      federation_rule_id: ENV.fetch("ANTHROPIC_FEDERATION_RULE_ID"),
      organization_id: ENV.fetch("ANTHROPIC_ORGANIZATION_ID"),
      service_account_id: ENV.fetch("ANTHROPIC_SERVICE_ACCOUNT_ID"),
      workspace_id: ENV["ANTHROPIC_WORKSPACE_ID"]
    )
  )

  message = client.messages.create(
    model: "claude-opus-5-6",
    max_tokens: 1024,
    messages: [{role: "user", content: "Hello, Claude"}]
  )
  puts message.content.find { it.type == :text }.text
  ```

  ```rust Rust
  // cargo add reqwest serde --features reqwest/form,reqwest/json,serde/derive
  // cargo add anyhow tokio --features tokio/macros,tokio/rt-multi-thread
  use std::env;

  use anthropic::{
      ClientBuilder,
      credentials::{IdentityToken, WorkloadIdentity},
      types::messages::{MessageCreateParams, MessageParam, Model},
  };

  const JWT_BEARER: &str = "urn:ietf:params:oauth:client-assertion-type:jwt-bearer";

  // ...

  #[derive(serde::Deserialize)]
  struct TokenResponse {
      access_token: String,
  }

  async fn fetch_okta_token() -> anyhow::Result<String> {
      // Build the RFC 7523 client_assertion JWT signed with your Okta app's private key
      let assertion = build_signed_client_assertion();
      let response = reqwest::Client::new()
          .post(format!("{}/v1/token", env::var("OKTA_ISSUER")?))
          .form(&[
              ("grant_type", "client_credentials"),
              ("scope", "anthropic.access"),
              ("client_assertion_type", JWT_BEARER),
              ("client_assertion", &assertion),
          ])
          .send()
          .await?;
      let token: TokenResponse = response.error_for_status()?.json().await?;
      Ok(token.access_token)
  }

  #[tokio::main]
  async fn main() -> anyhow::Result<()> {
      let workload = WorkloadIdentity::builder()
          .identity_token(IdentityToken::from_fn(fetch_okta_token))
          .federation_rule_id(env::var("ANTHROPIC_FEDERATION_RULE_ID")?)
          .organization_id(env::var("ANTHROPIC_ORGANIZATION_ID")?)
          .service_account_id(env::var("ANTHROPIC_SERVICE_ACCOUNT_ID")?)
          .workspace_id(env::var("ANTHROPIC_WORKSPACE_ID").unwrap_or_default())
          .build();
      let client = ClientBuilder::from_env().credentials(workload).build()?;

      let question = MessageParam::user("Hello, Claude");
      let params = MessageCreateParams::builder()
          .model(Model::ClaudeOpus5_6)
          .max_tokens(1024)
          .messages([question])
          .build();
      let message = client.messages().create(params).await?;
      println!("{}", message.text());
      Ok(())
  }
  ```
</CodeGroup>
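
The examples leave the client assertion to you. The following is a minimal sketch of `build_signed_client_assertion`, assuming an unencrypted RSA private key, RS256 signing through the `openssl` CLI, and a five-minute lifetime. The `OKTA_CLIENT_ID`, `OKTA_KEY_ID`, and `OKTA_PRIVATE_KEY_FILE` variables and the other function names are hypothetical. In production, a maintained JWT library or a key management service is usually a better signer.

```python
import base64
import json
import os
import subprocess
import time
import uuid
from typing import Callable


def b64url(data: bytes) -> str:
    return base64.urlsafe_b64encode(data).rstrip(b"=").decode("ascii")


# Hypothetical helper: assembles the JWT and delegates signing to `sign`.
def make_client_assertion(
    client_id: str, issuer_url: str, kid: str, sign: Callable[[bytes], bytes]
) -> str:
    now = int(time.time())
    header = {"alg": "RS256", "typ": "JWT", "kid": kid}
    claims = {
        "iss": client_id,  # For client authentication, iss and sub are the Client ID.
        "sub": client_id,
        "aud": f"{issuer_url}/v1/token",  # The token endpoint that receives the JWT.
        "iat": now,
        "exp": now + 300,  # Assumption: a five-minute lifetime.
        "jti": str(uuid.uuid4()),  # Unique for each assertion.
    }
    signing_input = ".".join(
        b64url(json.dumps(part, separators=(",", ":")).encode())
        for part in (header, claims)
    )
    return f"{signing_input}.{b64url(sign(signing_input.encode()))}"


# Assumption: openssl is on PATH. SHA-256 with an RSA key yields an RS256 signature.
def openssl_sign(signing_input: bytes) -> bytes:
    key_path = os.environ["OKTA_PRIVATE_KEY_FILE"]  # Hypothetical variable
    return subprocess.run(
        ["openssl", "dgst", "-sha256", "-binary", "-sign", key_path],
        input=signing_input,
        capture_output=True,
        check=True,
    ).stdout


def build_signed_client_assertion() -> str:
    return make_client_assertion(
        os.environ["OKTA_CLIENT_ID"],  # Hypothetical variable
        os.environ["OKTA_ISSUER"],
        os.environ["OKTA_KEY_ID"],  # Hypothetical variable: kid of the registered JWK
        openssl_sign,
    )
```

The assertion’s `aud` is Okta’s token endpoint, not `https://api.anthropic.com`. That second value belongs in the access token Okta issues.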

In the SDK, pass your Okta token through the option for your language:

* **Python and Ruby:** `identity_token_provider`
* **TypeScript:** `identityTokenProvider`
* **PHP:** `identityProvider`
* **C#:** `IdentityTokenProvider`
* **Go:** `option.WithFederationTokenProvider()`
* **Java:** `IdentityTokenConfig`
* **Rust:** `.identity_token()`

Where that option takes a token provider, the SDK calls the provider each time the Anthropic access token approaches expiry. The provider should return a fresh token on each call rather than caching one indefinitely. The `ant` CLI rereads `ANTHROPIC_IDENTITY_TOKEN_FILE` on each exchange, so refresh that file on a timer for long-running shells.
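
One way to refresh the token file on a timer is sketched here. It writes each token to a temporary file and renames it into place, so a reader never sees a partially written token. The function names are hypothetical, and `fetch_token` is assumed to be a function such as `fetch_okta_token` from the Python example.

```python
import logging
import os
import tempfile
import threading
from typing import Callable


# Hypothetical helper: replaces the token file in a single rename.
def write_token(path: str, token: str) -> None:
    # mkstemp creates a file that only the current user can read and write.
    fd, temp_path = tempfile.mkstemp(dir=os.path.dirname(os.path.abspath(path)))
    try:
        with os.fdopen(fd, "w") as temp_file:
            temp_file.write(token)
        os.replace(temp_path, path)
    except BaseException:
        os.unlink(temp_path)
        raise


# Hypothetical helper: refreshes immediately, then every `interval` seconds until stopped.
def refresh_token_file(
    path: str, fetch_token: Callable[[], str], interval: float, stop: threading.Event
) -> None:
    while True:
        try:
            write_token(path, fetch_token())
        except Exception:
            # Keep the previous file and try again on the next tick.
            logging.exception("Okta token refresh failed")
        if stop.wait(interval):
            return
```

Choose an `interval` shorter than the Okta token’s lifetime. As the Java example notes, a token with a `jti` claim fails once it has been used, so the file might also need a new token before each exchange.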

## Verify the setup

A successful exchange returns an `access_token` starting with `sk-ant-oat01-` and an `expires_in` value in seconds.

If the exchange fails with an opaque `401` `authentication_error` response (message `Authentication failed`), check the [authentication history page](https://platform.claude.com/keys/workload-identity?tab=history) in the Claude Console for the deny reason. Then see [Troubleshoot a failed exchange](https://platform.claude.com/docs/en/manage-claude/wif-reference#troubleshoot-a-failed-exchange). The most common Okta-side cause is an `issuer_url` mismatch: the `issuer_url` must include the `/oauth2/<auth-server-id>` path, because the Okta org authorization server is not usable.
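
To test the exchange without an SDK, you can send the same request as the cURL example and inspect the result. This is a minimal sketch with hypothetical function names, and it assumes the four `ANTHROPIC_*` ID variables from the cURL example are set.

```python
import json
import os
from urllib.error import HTTPError
from urllib.request import Request, urlopen


# Hypothetical helper: returns the HTTP status and, on success, the parsed body.
def exchange(okta_jwt: str) -> tuple[int, dict]:
    payload = {
        "grant_type": "urn:ietf:params:oauth:grant-type:jwt-bearer",
        "assertion": okta_jwt,
        "federation_rule_id": os.environ["ANTHROPIC_FEDERATION_RULE_ID"],
        "organization_id": os.environ["ANTHROPIC_ORGANIZATION_ID"],
        "service_account_id": os.environ["ANTHROPIC_SERVICE_ACCOUNT_ID"],
        "workspace_id": os.environ["ANTHROPIC_WORKSPACE_ID"],
    }
    request = Request(
        "https://api.anthropic.com/v1/oauth/token",
        data=json.dumps(payload).encode(),  # Sending data makes this a POST.
        headers={"content-type": "application/json"},
    )
    try:
        with urlopen(request, timeout=10) as response:
            return response.status, json.load(response)
    except HTTPError as error:
        return error.code, {}


# Hypothetical helper: describes the outcome without printing the token.
def summarize(status: int, body: dict) -> str:
    if status == 401:
        return "denied: check the authentication history page"
    if body.get("access_token", "").startswith("sk-ant-oat01-"):
        return f"ok: token expires in {body['expires_in']} seconds"
    return f"unexpected response: HTTP {status}"
```

Call it as `print(summarize(*exchange(okta_jwt)))` with a freshly issued Okta token.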

## Scope your rule

<Warning>
  Multiple service apps under the same Okta authorization server share the same issuer. A rule that omits `subject_prefix` matches every service app on that server, so any team that can register one could obtain a federated Anthropic token.
</Warning>

Lock the rule’s `match` block to the narrowest scope that fits your use case:

* **Pin the exact Client ID:** Set `subject_prefix` to the service app’s full Client ID with no trailing `*`.
* **Pin the audience:** Match the `audience` value you configured on the authorization server so Anthropic rejects tokens issued for a different audience.
* **Match on custom claims:** For finer-grained scoping, add claims in the authorization server’s **Claims** tab and match them with the rule’s `claims` map or a CEL `condition`.
* **Use one rule for each service app:** Create a separate federation rule for each service app rather than sharing one rule across apps.
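
If you keep rule definitions in source control, a small check can catch overly broad rules before you submit them. The following sketch assumes rules use the JSON shape shown on this page and that you supply the set of full Client IDs for your service apps. The `scoping_problems` helper is hypothetical.

```python
EXPECTED_AUDIENCE = "https://api.anthropic.com"


# Hypothetical helper. Assumption: client_ids holds full Okta Client IDs.
def scoping_problems(rule: dict, client_ids: set[str]) -> list[str]:
    match = rule.get("match", {})
    subject = match.get("subject_prefix")
    problems = []
    if not subject:
        problems.append("subject_prefix is missing")
    elif subject not in client_ids:
        # Catches a trailing "*" as well as a truncated Client ID.
        problems.append("subject_prefix is not a full Client ID")
    if match.get("audience") != EXPECTED_AUDIENCE:
        problems.append("audience is not pinned")
    return problems
```

The check also flags rules that match only on custom claims, so review those by hand.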

## Next steps

* Review the [WIF reference](https://platform.claude.com/docs/en/manage-claude/wif-reference) for the full credential resolution order and profile configuration.
* See [Rule matching semantics](https://platform.claude.com/docs/en/manage-claude/wif-reference#rule-matching-semantics) to match on custom Okta claims with CEL expressions.