---
title: Use WIF with SPIFFE
url: https://platform.claude.com/docs/en/manage-claude/wif-providers/spiffe
description: Authenticate SPIFFE workloads to the Claude API using JWT-SVIDs from SPIRE or any other SPIFFE-conformant issuer.
---

[SPIFFE](https://spiffe.io/) is the CNCF standard for issuing identity to workloads. [SPIRE](https://spiffe.io/docs/latest/spire-about/) is its open-source reference implementation, and several commercial products also issue SPIFFE-conformant identities. Anthropic federates with any SPIFFE implementation that emits OIDC-compatible JWT-SVIDs (SPIFFE Verifiable Identity Documents in JWT form). For a list of implementations, see [Commercial software that implements SPIFFE](https://spiffe.io/docs/latest/spiffe-about/overview/#commercial-software-that-implements-spiffe) on the SPIFFE project site.

In `discovery` mode, Anthropic reads an OIDC discovery document at a public HTTPS URL, subject to the constraints in [URL fields](https://platform.claude.com/docs/en/manage-claude/wif-reference#url-fields). In `inline` mode, you register the JSON Web Key Set (JWKS) directly.

The JWT-SVID spec defines `sub` as the workload’s SPIFFE ID, and the SPIFFE Workload API requires the caller to supply `aud` at fetch time. Those two claims therefore behave the same way in every implementation. Anthropic also requires `iss` and `iat`, which the JWT-SVID spec does not mandate, so configure your implementation to populate both. In SPIRE, `iss` comes from the `jwt_issuer` server setting, and SPIRE sets `iat` automatically. With those claims in place, the [Configure Anthropic](https://platform.claude.com/docs/en/manage-claude/wif-providers/spiffe#configure-anthropic), [Acquire and use the token](https://platform.claude.com/docs/en/manage-claude/wif-providers/spiffe#acquire-and-use-the-token), and [Scope your rule](https://platform.claude.com/docs/en/manage-claude/wif-providers/spiffe#scope-your-rule) sections of this guide apply to any SPIFFE implementation.

SPIFFE assigns every workload a stable identity URI of the form `spiffe://<trust-domain>/<path>`, and SPIRE issues that identity as a JWT-SVID on demand through the Workload API. A JWT-SVID is an ordinary signed JSON Web Token (JWT).
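
Because a SPIFFE ID is a URI, a standard URL parser can separate the trust domain from the workload path. The following is a minimal sketch: `split_spiffe_id` is a hypothetical helper, and it checks only the scheme and host, not the full SPIFFE ID grammar.

```python
from urllib.parse import urlsplit


def split_spiffe_id(spiffe_id: str) -> tuple[str, str]:
    """Hypothetical helper: return (trust_domain, path) for a SPIFFE ID."""
    parts = urlsplit(spiffe_id)
    # Only a basic shape check; a SPIFFE library enforces the full grammar.
    if parts.scheme != "spiffe" or not parts.netloc:
        raise ValueError(f"not a SPIFFE ID: {spiffe_id!r}")
    return parts.netloc, parts.path


trust_domain, path = split_spiffe_id("spiffe://prod.example.com/ns/inference/sa/worker")
print(trust_domain)  # prod.example.com
print(path)  # /ns/inference/sa/worker
```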

The [SPIRE OIDC Discovery Provider](https://github.com/spiffe/spire/blob/main/support/oidc-discovery-provider/README.md) connects a SPIRE trust domain to standard OIDC. This standalone helper publishes `/.well-known/openid-configuration` and a JWKS endpoint for the trust domain’s JWT signing keys. With the discovery provider running, a JWT-SVID validates like any other OIDC token. Register the discovery URL as a federation issuer and write a federation rule that matches the workload’s SPIFFE ID. Then have the workload present its JWT-SVID to Anthropic’s token-exchange endpoint.

This page’s examples use SPIRE and apply anywhere SPIRE Agent runs: Kubernetes pods, virtual machines, and bare-metal hosts.

<Note>
  If your Kubernetes cluster does not run SPIRE and you want to authenticate with the cluster’s native projected service-account tokens instead, see [Use WIF with Kubernetes](https://platform.claude.com/docs/en/manage-claude/wif-providers/kubernetes).
</Note>

## Prerequisites

* Familiarity with [Workload Identity Federation (WIF) concepts](https://platform.claude.com/docs/en/manage-claude/workload-identity-federation#concepts): service accounts, federation issuers, and federation rules.
* A SPIFFE deployment with workload identities issued, and registration entries for the workloads that need to call the Claude API. The examples on this page use SPIRE Server and Agent.
* Either an OIDC discovery endpoint for the trust domain that is publicly reachable over HTTPS (in SPIRE, the [OIDC Discovery Provider](https://github.com/spiffe/spire/blob/main/support/oidc-discovery-provider/README.md)), or the JWKS exported for `inline` registration.
* Your SPIFFE issuer configured to set the `iss` claim on JWT-SVIDs to the value you register as the federation issuer’s `issuer_url`. For `discovery` mode, this is the discovery endpoint’s public URL (in SPIRE, the `jwt_issuer` server setting).
* JWT-SVIDs available to your workloads. WIF accepts JWT-SVIDs only, not X.509-SVIDs.
* Permission to create service accounts, federation issuers, and federation rules in the Claude Console for your Anthropic organization.

The audience value to request when fetching a JWT-SVID is always `https://api.anthropic.com`. Use this value in spiffe-helper’s `jwt_audience`, the Workload API `FetchJWTSVID` call, and the federation rule’s `audience` matcher.

## Configure SPIRE

The instructions in this section are SPIRE-specific. If you use a different SPIFFE issuer, configure its OIDC discovery endpoint and JWT-SVID retrieval according to its own documentation, then continue at [Configure Anthropic](https://platform.claude.com/docs/en/manage-claude/wif-providers/spiffe#configure-anthropic).

If you already run SPIRE with the OIDC Discovery Provider, federating with Anthropic requires three things on the SPIRE side:

* A `jwt_issuer` that matches the discovery URL
* A registration entry for the workload that calls the Claude API
* A way for that workload to fetch a JWT-SVID with the Anthropic audience

The following subsections walk through each. The configuration snippets show only the settings relevant to Anthropic federation, not complete SPIRE deployment configs.

<Tip>
  Setting up SPIRE for the first time? Deploy SPIRE Server and Agent following the [SPIRE quickstart](https://spiffe.io/docs/latest/try/), then add the [OIDC Discovery Provider](https://github.com/spiffe/spire/blob/main/support/oidc-discovery-provider/README.md) as a separate service alongside SPIRE Server. Discovery-mode federation depends on the provider being deployed and publicly reachable. The provider is not part of a default SPIRE install.
</Tip>

### Verify the JWT issuer

In `discovery` mode, Anthropic validates a JWT-SVID by matching its `iss` claim against a registered federation issuer and fetching the JWKS that the issuer’s discovery document points to. Two SPIRE settings must therefore agree. SPIRE Server’s `jwt_issuer` becomes the `iss` claim in every issued JWT-SVID. The OIDC Discovery Provider’s `domains` list names the hostnames on which the provider serves the discovery document and JWKS, so it must include the host from `jwt_issuer`. The `jwt_issuer` URL is what you register with Anthropic.

The trust domain and the issuer URL are independent. The trust domain (`spiffe://prod.example.com`) scopes the `sub` claim. The issuer URL (`https://oidc-discovery.prod.example.com`) is where Anthropic fetches signing keys. They do not need to share a hostname.

Confirm `jwt_issuer` is set in SPIRE Server’s configuration and points at the discovery provider’s public URL.

The following example also sets `default_jwt_svid_ttl`, the default JWT-SVID lifetime. SPIRE’s built-in default is 5 minutes, which is short enough to require continuous rotation (see [Run spiffe-helper](https://platform.claude.com/docs/en/manage-claude/wif-providers/spiffe#run-spiffe-helper)). Anthropic’s token-exchange endpoint rejects any identity token whose lifetime exceeds the federation issuer’s configured maximum, which is 1 hour by default (see [Validation rules](https://platform.claude.com/docs/en/manage-claude/wif-reference#validation-rules)). This check applies to every SPIFFE implementation, not only SPIRE. Keep `default_jwt_svid_ttl` (and any override on a registration entry) at or below that maximum.

```text server.conf
server {
    trust_domain         = "prod.example.com"
    jwt_issuer           = "https://oidc-discovery.prod.example.com"
    default_jwt_svid_ttl = "5m"
    # ...
}
```
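
You can approximate the lifetime limit locally before you attempt an exchange. This sketch assumes the lifetime is measured as `exp` minus `iat`; the `lifetime_within_limit` helper and the timestamps are hypothetical, and the server-side check may differ in detail.

```python
# The issuer's default maximum token lifetime is 1 hour.
DEFAULT_MAX_LIFETIME_SECONDS = 3600


def lifetime_within_limit(
    claims: dict, max_seconds: int = DEFAULT_MAX_LIFETIME_SECONDS
) -> bool:
    """Hypothetical helper. Assumes lifetime is exp - iat, in seconds."""
    return claims["exp"] - claims["iat"] <= max_seconds


issued_at = 1_700_000_000  # placeholder Unix timestamp
five_minutes = {"iat": issued_at, "exp": issued_at + 5 * 60}
two_hours = {"iat": issued_at, "exp": issued_at + 2 * 3600}

print(lifetime_within_limit(five_minutes))  # True
print(lifetime_within_limit(two_hours))  # False
```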

In the OIDC Discovery Provider’s configuration, the same hostname must appear under `domains`, and the provider must be able to reach SPIRE Server’s API socket. The discovery document and JWKS must be served over HTTPS. Terminate TLS with the provider’s built-in ACME support, or put the provider behind a load balancer that terminates TLS.

```text oidc-discovery-provider.conf
domains = ["oidc-discovery.prod.example.com"]

server_api {
    address = "unix:///run/spire/sockets/private/api.sock"
}

acme {
    email        = "platform@example.com"
    tos_accepted = true
}
```

<Note>
  The example uses `server_api`, which connects the discovery provider to SPIRE Server’s privileged API socket. The provider also accepts a `workload_api` block (with `socket_path` and `trust_domain`) that obtains the bundle through a SPIRE Agent’s Workload API instead. Use it when the discovery provider should not have access to the Server API or runs on a node that cannot reach the Server.
</Note>
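
Because the issuer URL lives in three places (`jwt_issuer`, `domains`, and the registered `issuer_url`), a small consistency check in your deployment pipeline can catch drift. This is a minimal sketch with a hypothetical `issuer_problems` helper. It assumes `iss` and `issuer_url` must match character for character.

```python
from urllib.parse import urlsplit


def issuer_problems(jwt_issuer: str, domains: list[str], issuer_url: str) -> list[str]:
    """Hypothetical helper: list mismatches between the three settings."""
    problems = []
    parts = urlsplit(jwt_issuer)
    if parts.scheme != "https":
        problems.append("jwt_issuer is not an HTTPS URL")
    if parts.hostname not in domains:
        problems.append("jwt_issuer host is missing from domains")
    # Assumption: the comparison is exact, so a trailing slash counts.
    if jwt_issuer != issuer_url:
        problems.append("jwt_issuer differs from the registered issuer_url")
    return problems


issuer = "https://oidc-discovery.prod.example.com"
domains = ["oidc-discovery.prod.example.com"]

print(issuer_problems(issuer, domains, issuer))  # []
print(issuer_problems(issuer, domains, issuer + "/"))
```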

### Register the workload

Each workload that calls the Claude API needs a SPIRE registration entry that maps its runtime selectors to a SPIFFE ID. If the workload is already registered, note its SPIFFE ID, which you use in the federation rule’s `subject_prefix`. If not, register it. For a Kubernetes pod, the selectors are typically the namespace and Kubernetes service account:

```bash
# Replace NODE_UID with the node's UID:
#   kubectl get node <node-name> -o jsonpath='{.metadata.uid}'
spire-server entry create \
  -spiffeID spiffe://prod.example.com/ns/inference/sa/worker \
  -parentID spiffe://prod.example.com/spire/agent/k8s_psat/prod-cluster/NODE_UID \
  -selector k8s:ns:inference \
  -selector k8s:sa:worker
```

<Note>
  The `parentID` shown is a single node’s auto-generated agent ID. For cluster-wide registration, parent the entry to a [node alias](https://spiffe.io/docs/latest/deploying/registering/#mapping-workloads-to-multiple-nodes) so it matches workloads on every node, as the [SPIRE Kubernetes quickstart](https://spiffe.io/docs/latest/try/getting-started-k8s/) does.
</Note>

Workloads outside Kubernetes use host-level selectors such as `unix:uid:1000` (`unix:path` is also available but requires `discover_workload_path = true` in the agent’s unix workload attestor configuration). Clusters running [spire-controller-manager](https://github.com/spiffe/spire-controller-manager) can declare entries with the `ClusterSPIFFEID` custom resource instead of calling `spire-server entry create` directly.
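
As a rough illustration of the declarative route, this sketch prints a `ClusterSPIFFEID` manifest as JSON that you could pipe to `kubectl apply -f -`. The resource name is hypothetical, and the API version and field names are assumptions to check against your spire-controller-manager release.

```python
import json

# Assumption: apiVersion and spec fields match your controller release.
cluster_spiffe_id = {
    "apiVersion": "spire.spiffe.io/v1alpha1",
    "kind": "ClusterSPIFFEID",
    "metadata": {"name": "inference-workloads"},  # hypothetical name
    "spec": {
        # Builds IDs of the form spiffe://<trust-domain>/ns/<ns>/sa/<sa>.
        "spiffeIDTemplate": (
            "spiffe://{{ .TrustDomain }}"
            "/ns/{{ .PodMeta.Namespace }}"
            "/sa/{{ .PodSpec.ServiceAccountName }}"
        ),
        # Limits the resource to pods in the "inference" namespace.
        "namespaceSelector": {
            "matchLabels": {"kubernetes.io/metadata.name": "inference"}
        },
    },
}

print(json.dumps(cluster_spiffe_id, indent=2))
```

Unlike the single entry created with the CLI, this selector covers every service account in the namespace, and each one receives its own SPIFFE ID.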

### Run spiffe-helper

[spiffe-helper](https://github.com/spiffe/spiffe-helper) is a sidecar utility that connects to the SPIRE Agent socket, fetches a JWT-SVID for a given audience, writes it to a file, and refetches it before expiry. The helper runs in daemon mode by default. The following example sets `daemon_mode = true` explicitly.

```text helper.conf
agent_address = "/run/spire/sockets/agent.sock"
# The JWT-SVID file is written under cert_dir
cert_dir      = "/var/run/secrets/anthropic.com"
daemon_mode   = true

jwt_svids = [{
    jwt_audience       = "https://api.anthropic.com"
    jwt_svid_file_name = "token"
}]
```

In Kubernetes, run spiffe-helper as a sidecar container that shares a memory-backed `emptyDir` volume (`medium: Memory`) with your application container. The bearer SVID then never reaches the node’s disk. Mount the SPIRE Agent socket from the host into the sidecar, mount the shared volume at `/var/run/secrets/anthropic.com` in both containers, and set `ANTHROPIC_IDENTITY_TOKEN_FILE=/var/run/secrets/anthropic.com/token` on the application container. On VMs and bare metal, run spiffe-helper as a system service alongside the workload and point both at a shared directory.
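
The Kubernetes layout can be sketched as a pod manifest, printed here as JSON. The container images, the volume names, the `spiffe-helper-config` ConfigMap holding `helper.conf`, and its mount path are all hypothetical placeholders. The `-config` flag is an assumption to confirm against your spiffe-helper release.

```python
import json

TOKEN_DIR = "/var/run/secrets/anthropic.com"

pod = {
    "apiVersion": "v1",
    "kind": "Pod",
    "metadata": {"name": "worker", "namespace": "inference"},
    "spec": {
        # Must satisfy the registration entry's k8s:sa selector.
        "serviceAccountName": "worker",
        "containers": [
            {
                "name": "app",
                "image": "registry.example.com/app:TAG",  # placeholder
                "env": [
                    {
                        "name": "ANTHROPIC_IDENTITY_TOKEN_FILE",
                        "value": f"{TOKEN_DIR}/token",
                    }
                ],
                # The application only reads the token.
                "volumeMounts": [
                    {"name": "token", "mountPath": TOKEN_DIR, "readOnly": True}
                ],
            },
            {
                "name": "spiffe-helper",
                "image": "registry.example.com/spiffe-helper:TAG",  # placeholder
                # Assumption: the helper takes its config path from -config.
                "args": ["-config", "/etc/spiffe-helper/helper.conf"],
                "volumeMounts": [
                    {"name": "token", "mountPath": TOKEN_DIR},
                    {"name": "agent-socket", "mountPath": "/run/spire/sockets"},
                    {"name": "helper-config", "mountPath": "/etc/spiffe-helper"},
                ],
            },
        ],
        "volumes": [
            # Memory-backed volume shared by both containers.
            {"name": "token", "emptyDir": {"medium": "Memory"}},
            {
                "name": "agent-socket",
                "hostPath": {"path": "/run/spire/sockets", "type": "Directory"},
            },
            # Hypothetical ConfigMap that contains helper.conf.
            {"name": "helper-config", "configMap": {"name": "spiffe-helper-config"}},
        ],
    },
}

print(json.dumps(pod, indent=2))
```

Nothing in this manifest waits for the first JWT-SVID to be written, so the application may need to retry until the token file exists.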

## Configure Anthropic

In the Claude Console, go to the [Workload identity](https://platform.claude.com/keys/workload-identity) page (`platform.claude.com/keys/workload-identity`), click **Connect workload**, and select **Custom OIDC**. The wizard walks you through registering the issuer, creating a service account, and creating a federation rule.

Use the following values whether you enter them in the wizard or send them to the [Admin API](https://platform.claude.com/docs/en/manage-claude/wif-admin-api):

**Federation issuer:** Register the OIDC Discovery Provider’s public URL in `discovery` mode. Anthropic fetches `/.well-known/openid-configuration` from this URL and follows the returned `jwks_uri` to retrieve the trust domain’s signing keys.

```json
{
  "name": "spire-prod",
  "issuer_url": "https://oidc-discovery.prod.example.com",
  "jwks": { "type": "discovery" }
}
```
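
To confirm that your endpoint supports this two-step lookup, you can reproduce it yourself. This is a minimal sketch, not Anthropic’s implementation: `fetch_json` and `discover_keys` are hypothetical helpers, and the canned responses stand in for a live discovery provider.

```python
import json
from urllib.request import urlopen


def fetch_json(url: str) -> dict:
    """Hypothetical helper: GET a URL and parse the JSON body."""
    with urlopen(url, timeout=10) as response:
        return json.load(response)


def discover_keys(issuer_url: str, fetch=fetch_json) -> list[dict]:
    """Hypothetical helper: read the discovery document, then follow jwks_uri."""
    discovery = fetch(issuer_url.rstrip("/") + "/.well-known/openid-configuration")
    return fetch(discovery["jwks_uri"])["keys"]


# Canned placeholder responses so the example runs without network access.
issuer = "https://oidc-discovery.prod.example.com"
responses = {
    f"{issuer}/.well-known/openid-configuration": {"jwks_uri": f"{issuer}/keys"},
    f"{issuer}/keys": {"keys": [{"kid": "example-key"}]},
}

print(discover_keys(issuer, fetch=responses.__getitem__))  # [{'kid': 'example-key'}]
```

Omit the `fetch` argument and run the script from outside your network to test public reachability.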

If the discovery provider is not reachable from the public internet, fetch the JWKS yourself (`curl https://oidc-discovery.prod.example.com/keys`). Then register the issuer with `"jwks": {"type": "inline", "keys": [...]}`, using the contents of the returned `keys` array. In `inline` mode, Anthropic only compares the `issuer_url` against the JWT-SVID’s `iss` claim and never attempts to reach it.
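
One way to assemble that request body from the fetched JWKS is sketched here. The `inline_issuer` helper is hypothetical, and the key in the example is a placeholder with no real key material.

```python
import json


def inline_issuer(name: str, issuer_url: str, jwks_json: str) -> dict:
    """Hypothetical helper: wrap a fetched JWKS in an inline issuer body."""
    # Copy only the contents of the "keys" array, not the outer JWKS object.
    keys = json.loads(jwks_json)["keys"]
    return {
        "name": name,
        "issuer_url": issuer_url,  # must equal the JWT-SVID's iss claim
        "jwks": {"type": "inline", "keys": keys},
    }


fetched = '{"keys": [{"kid": "example-key", "kty": "EC"}]}'  # placeholder JWKS
body = inline_issuer("spire-prod", "https://oidc-discovery.prod.example.com", fetched)
print(json.dumps(body, indent=2))
```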

<Warning>
  SPIRE rotates JWT signing keys frequently, by default on the same schedule as the CA (`ca_ttl`, 24 hours). If you register the issuer with an inline JWKS instead of a discovery URL, you must update the JWKS every time SPIRE rotates. Add the new key before workloads start presenting it, and **remove superseded keys** once tokens signed with them have expired. Stale keys left in an inline JWKS remain trusted indefinitely.
</Warning>

To automate JWKS updates without exposing a public discovery endpoint, configure a SPIRE Server [BundlePublisher](https://spiffe.io/docs/latest/deploying/spire_server/#built-in-plugins) plugin (`aws_s3`, `gcp_cloudstorage`, or `k8s_configmap`) with `format = "jwks"`. The plugin pushes the JWT signing keys to external storage on every rotation. Then update the issuer’s inline keys through the Admin API. See [Federation issuers](https://platform.claude.com/docs/en/manage-claude/wif-admin-api#federation-issuers).
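
An update job has to add new keys right away and drop superseded keys only after their tokens expire. The following sketch shows one possible policy, assuming every key carries a `kid` and the job runs periodically. The `next_inline_keys` helper, the `missing_since` state, and the key IDs are hypothetical.

```python
def next_inline_keys(
    registered: list[dict],
    published: list[dict],
    missing_since: dict[str, int],
    now: int,
    max_svid_ttl: int,
) -> list[dict]:
    """Hypothetical helper: compute the key list to send to the Admin API."""
    published_kids = {key["kid"] for key in published}
    keys = list(published)  # every currently published key is included
    for key in registered:
        kid = key["kid"]
        if kid in published_kids:
            missing_since.pop(kid, None)
            continue
        # Record when the key was first seen missing from the published set.
        first_missing = missing_since.setdefault(kid, now)
        if now - first_missing < max_svid_ttl:
            keys.append(key)  # tokens signed with it may still be unexpired
        else:
            del missing_since[kid]  # grace period over, drop the key
    return keys


state: dict[str, int] = {}  # persist this between runs
old, new = {"kid": "old"}, {"kid": "new"}

during = next_inline_keys([old], [new], state, now=0, max_svid_ttl=300)
after = next_inline_keys(during, [new], state, now=300, max_svid_ttl=300)
print([key["kid"] for key in during])  # ['new', 'old']
print([key["kid"] for key in after])  # ['new']
```

Set `max_svid_ttl` to the longest JWT-SVID lifetime in the trust domain, including any overrides on registration entries.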

**Federation rule:** Match the JWT-SVID’s `sub` (the SPIFFE ID) and the `aud` you configured spiffe-helper to request. SPIFFE IDs are URI strings, and `subject_prefix` matches them as opaque text, so both an exact value and a prefix with a trailing `*` work. For more complex patterns, use a Common Expression Language (CEL) `condition`.

```json
{
  "name": "spire-inference-worker",
  "issuer_id": "fdis_...",
  "match": {
    "subject_prefix": "spiffe://prod.example.com/ns/inference/sa/worker",
    "audience": "https://api.anthropic.com"
  },
  "target": {
    "type": "service_account",
    "service_account_id": "svac_..."
  },
  "workspace_id": "wrkspc_...",
  "oauth_scope": "workspace:developer",
  "token_lifetime_seconds": 600
}
```

`token_lifetime_seconds` is the lifetime of the Anthropic access token the exchange returns, not of the JWT-SVID. The SDK refreshes the access token automatically.

Be as specific as the workload allows. Loosen `subject_prefix` to `spiffe://prod.example.com/ns/inference/*` only if every workload registered under that path should map to the same Anthropic service account. After you create the rule, set the workload’s `ANTHROPIC_FEDERATION_RULE_ID` environment variable to the rule’s `fdrl_...` ID.
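
To see how an exact value and a trailing `*` differ, here is an approximate local model of the two matchers. It is a sketch based on the behavior this page describes, not the server’s implementation; `rule_matches` and the `batch` service account are hypothetical, and CEL conditions are ignored.

```python
def rule_matches(match: dict, claims: dict) -> bool:
    """Hypothetical model of the subject_prefix and audience matchers."""
    pattern = match["subject_prefix"]
    if pattern.endswith("*"):
        subject_ok = claims["sub"].startswith(pattern[:-1])  # prefix match
    else:
        subject_ok = claims["sub"] == pattern  # exact match
    # A JWT aud claim can be a single string or a list of strings.
    aud = claims["aud"]
    audiences = [aud] if isinstance(aud, str) else aud
    expected = match.get("audience")
    return subject_ok and (expected is None or expected in audiences)


AUDIENCE = "https://api.anthropic.com"
namespace = "spiffe://prod.example.com/ns/inference"
exact = {"subject_prefix": f"{namespace}/sa/worker", "audience": AUDIENCE}
loose = {"subject_prefix": f"{namespace}/*", "audience": AUDIENCE}
batch = {"sub": f"{namespace}/sa/batch", "aud": [AUDIENCE]}  # hypothetical workload

print(rule_matches(exact, batch))  # False
print(rule_matches(loose, batch))  # True
```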

## Acquire and use the token

The SDK can get the JWT-SVID in two ways:

* **From a file.** spiffe-helper keeps the JWT-SVID in a file, and the SDK reads that file. This takes the least code and works in every SDK language.
* **From a token provider.** You pass the SDK a token provider that fetches the JWT-SVID from the SPIFFE Workload API, so you don’t need spiffe-helper. This needs a SPIFFE Workload API client library in your application’s language; Python and Go have mature ones. The Java SDK doesn’t accept a token provider, so in Java, use the file.

<Tabs>
  <Tab title="File-based with spiffe-helper">
    With spiffe-helper writing a fresh JWT-SVID to `/var/run/secrets/anthropic.com/token`, set `ANTHROPIC_IDENTITY_TOKEN_FILE` to that path. Also set the other federation environment variables that the following sample reads. The SDK reads the file on every token exchange, so it always picks up the most recently rotated SVID. It also refreshes the Anthropic access token automatically before it expires. See [Environment variables](https://platform.claude.com/docs/en/manage-claude/wif-reference#environment-variables) for where each value comes from.

    <CodeGroup>
      ```bash cURL
      JWT=$(cat "$ANTHROPIC_IDENTITY_TOKEN_FILE")

      ACCESS_TOKEN=$(curl -sS https://api.anthropic.com/v1/oauth/token \
        -H "content-type: application/json" \
        -d @- <<JSON | jq -r .access_token
      {
        "grant_type": "urn:ietf:params:oauth:grant-type:jwt-bearer",
        "assertion": "$JWT",
        "federation_rule_id": "$ANTHROPIC_FEDERATION_RULE_ID",
        "organization_id": "$ANTHROPIC_ORGANIZATION_ID",
        "service_account_id": "$ANTHROPIC_SERVICE_ACCOUNT_ID",
        "workspace_id": "$ANTHROPIC_WORKSPACE_ID"
      }
      JSON
      )

      curl https://api.anthropic.com/v1/messages \
        -H "authorization: Bearer $ACCESS_TOKEN" \
        -H "anthropic-version: 2026-10-21" \
        -H "content-type: application/json" \
        -d '{
          "model": "claude-opus-5-6",
          "max_tokens": 1024,
          "messages": [{"role": "user", "content": "Hello, Claude"}]
        }'
      ```

      ```bash CLI
      # Reads the JWT-SVID that spiffe-helper writes to
      # ANTHROPIC_IDENTITY_TOKEN_FILE, plus ANTHROPIC_FEDERATION_RULE_ID,
      # ANTHROPIC_ORGANIZATION_ID, and ANTHROPIC_SERVICE_ACCOUNT_ID.
      # For a rule enabled for all workspaces or more than one, set ANTHROPIC_PROFILE
      # to a federation profile that sets workspace_id.
      ant messages create \
        --model claude-opus-5-6 \
        --max-tokens 1024 \
        --message '{role: user, content: "Hello, Claude"}'
      ```

      ```python Python
      import anthropic

      # Reads the JWT-SVID that spiffe-helper writes to
      # ANTHROPIC_IDENTITY_TOKEN_FILE, plus ANTHROPIC_FEDERATION_RULE_ID,
      # ANTHROPIC_ORGANIZATION_ID, ANTHROPIC_SERVICE_ACCOUNT_ID, and ANTHROPIC_WORKSPACE_ID.
      client = anthropic.Anthropic()

      message = client.messages.create(
          model="claude-opus-5-6",
          max_tokens=1024,
          messages=[{"role": "user", "content": "Hello, Claude"}],
      )
      print(next(block.text for block in message.content if block.type == "text"))
      ```

      ```typescript TypeScript
      import Anthropic from "@anthropic-ai/sdk";

      // Reads the JWT-SVID that spiffe-helper writes to
      // ANTHROPIC_IDENTITY_TOKEN_FILE, plus ANTHROPIC_FEDERATION_RULE_ID,
      // ANTHROPIC_ORGANIZATION_ID, ANTHROPIC_SERVICE_ACCOUNT_ID, and ANTHROPIC_WORKSPACE_ID.
      const client = new Anthropic();

      const message = await client.messages.create({
        model: "claude-opus-5-6",
        max_tokens: 1024,
        messages: [{ role: "user", content: "Hello, Claude" }]
      });
      for (const block of message.content) {
        if (block.type === "text") {
          console.log(block.text);
        }
      }
      ```

      ```csharp C#
      using Anthropic;
      using Anthropic.Models.Messages;

      // Reads the JWT-SVID that spiffe-helper writes to
      // ANTHROPIC_IDENTITY_TOKEN_FILE, plus ANTHROPIC_FEDERATION_RULE_ID,
      // ANTHROPIC_ORGANIZATION_ID, ANTHROPIC_SERVICE_ACCOUNT_ID, and ANTHROPIC_WORKSPACE_ID.
      using var client = new AnthropicClient();

      var message = await client.Messages.Create(new()
      {
          Model = Model.ClaudeOpus5_6,
          MaxTokens = 1024,
          Messages = [new UserMessageParam { Content = "Hello, Claude" }],
      });
      foreach (var block in message.Content)
      {
          if (block.Value is TextBlock textBlock)
          {
              Console.WriteLine(textBlock.Text);
          }
      }
      ```

      ```go Go
      package main

      import (
      	"context"
      	"fmt"

      	"github.com/anthropics/anthropic-sdk-go/v2"
      )

      func main() {
      	// Reads the JWT-SVID that spiffe-helper writes to
      	// ANTHROPIC_IDENTITY_TOKEN_FILE, plus ANTHROPIC_FEDERATION_RULE_ID,
      	// ANTHROPIC_ORGANIZATION_ID, ANTHROPIC_SERVICE_ACCOUNT_ID, and ANTHROPIC_WORKSPACE_ID.
      	client := anthropic.NewClient()

      	message, err := client.Messages.New(context.TODO(), anthropic.MessageNewParams{
      		Model:     anthropic.ModelClaudeOpus5_6,
      		MaxTokens: 1024,
      		Messages: []anthropic.MessageParam{
      			anthropic.NewUserMessage(anthropic.NewTextBlock("Hello, Claude")),
      		},
      	})
      	if err != nil {
      		panic(err)
      	}
      	// Print the first text block of the response.
      	for _, block := range message.Content {
      		if textBlock, ok := block.AsAny().(anthropic.TextBlock); ok {
      			fmt.Println(textBlock.Text)
      			break
      		}
      	}
      }
      ```

      ```java Java
      // Reads the JWT-SVID that spiffe-helper writes to
      // ANTHROPIC_IDENTITY_TOKEN_FILE, plus ANTHROPIC_FEDERATION_RULE_ID,
      // ANTHROPIC_ORGANIZATION_ID, ANTHROPIC_SERVICE_ACCOUNT_ID, and ANTHROPIC_WORKSPACE_ID.
      AnthropicClient client = AnthropicOkHttpClient.fromEnv();

      var message = client.messages().create(MessageCreateParams.builder()
          .model(Model.CLAUDE_OPUS_5_6)
          .maxTokens(1024)
          .addUserMessage("Hello, Claude")
          .build());

      IO.println(message.content());
      ```

      ```php PHP
      <?php

      require __DIR__ . '/vendor/autoload.php'; // Composer autoloader

      use Anthropic\Client;

      // Reads the JWT-SVID that spiffe-helper writes to
      // ANTHROPIC_IDENTITY_TOKEN_FILE, plus ANTHROPIC_FEDERATION_RULE_ID,
      // ANTHROPIC_ORGANIZATION_ID, ANTHROPIC_SERVICE_ACCOUNT_ID, and ANTHROPIC_WORKSPACE_ID.
      $client = new Client();

      $message = $client->messages->create(
          model: 'claude-opus-5-6',
          maxTokens: 1024,
          messages: [['role' => 'user', 'content' => 'Hello, Claude']],
      );
      $textBlock = array_find($message->content, static fn ($block): bool => $block->type === 'text');
      echo $textBlock->text, PHP_EOL;
      ```

      ```ruby Ruby
      require "anthropic"

      # Reads the JWT-SVID that spiffe-helper writes to
      # ANTHROPIC_IDENTITY_TOKEN_FILE, plus ANTHROPIC_FEDERATION_RULE_ID,
      # ANTHROPIC_ORGANIZATION_ID, ANTHROPIC_SERVICE_ACCOUNT_ID, and ANTHROPIC_WORKSPACE_ID.
      client = Anthropic::Client.new

      message = client.messages.create(
        model: "claude-opus-5-6",
        max_tokens: 1024,
        messages: [{role: "user", content: "Hello, Claude"}]
      )
      puts message.content.find { it.type == :text }.text
      ```

      ```rust Rust
      // Reads the JWT-SVID that spiffe-helper writes to
      // ANTHROPIC_IDENTITY_TOKEN_FILE, plus ANTHROPIC_FEDERATION_RULE_ID,
      // ANTHROPIC_ORGANIZATION_ID, ANTHROPIC_SERVICE_ACCOUNT_ID, and ANTHROPIC_WORKSPACE_ID.
      let client = anthropic::Client::from_env()?;

      let question = MessageParam::user("Hello, Claude");
      let params = MessageCreateParams::new(Model::ClaudeOpus5_6, [question], 1024);
      let message = client.messages().create(params).await?;
      println!("{}", message.text());
      ```
    </CodeGroup>
  </Tab>

  <Tab title="Token provider through the SPIFFE Workload API">
    In every SDK language except Java, workloads that use a SPIFFE Workload API client library can skip spiffe-helper. Instead, they pass the SDK a token provider that fetches a fresh JWT-SVID from the agent socket. The SDK calls the provider before each token exchange, so the workload always presents an unexpired SVID. Python ([py-spiffe](https://github.com/HewlettPackard/py-spiffe)) and Go ([go-spiffe](https://github.com/spiffe/go-spiffe)) have mature Workload API clients.

    <CodeGroup exclude="shell, typescript, java, csharp, php, ruby">
      ```python Python
      import os
      import anthropic
      from anthropic import WorkloadIdentityCredentials
      from spiffe import JwtSource

      AUDIENCE = "https://api.anthropic.com"

      # Connects to the SPIRE Agent socket at SPIFFE_ENDPOINT_SOCKET.
      jwt_source = JwtSource()


      def fetch_jwt_svid() -> str:
          svid = jwt_source.fetch_svid(audience={AUDIENCE})  # audience is a set of strings
          return svid.token


      client = anthropic.Anthropic(
          credentials=WorkloadIdentityCredentials(
              identity_token_provider=fetch_jwt_svid,
              federation_rule_id=os.environ["ANTHROPIC_FEDERATION_RULE_ID"],
              organization_id=os.environ["ANTHROPIC_ORGANIZATION_ID"],
              service_account_id=os.environ["ANTHROPIC_SERVICE_ACCOUNT_ID"],
              workspace_id=os.environ.get("ANTHROPIC_WORKSPACE_ID"),
          ),
      )

      message = client.messages.create(
          model="claude-opus-5-6",
          max_tokens=1024,
          messages=[{"role": "user", "content": "Hello, Claude"}],
      )
      print(next(block.text for block in message.content if block.type == "text"))
      ```

      ```go Go
      package main

      import (
      	"context"
      	"fmt"
      	"os"

      	"github.com/anthropics/anthropic-sdk-go/v2"
      	"github.com/anthropics/anthropic-sdk-go/v2/option"
      	"github.com/spiffe/go-spiffe/v2/svid/jwtsvid"
      	"github.com/spiffe/go-spiffe/v2/workloadapi"
      )

      const audience = "https://api.anthropic.com"

      func main() {
      	ctx := context.Background()
      	// Connects to the SPIRE Agent socket at SPIFFE_ENDPOINT_SOCKET.
      	source, err := workloadapi.NewJWTSource(ctx)
      	if err != nil {
      		panic(err)
      	}
      	defer source.Close()

      	// The SDK calls this provider before each token exchange.
      	fetchJWTSVID := func(ctx context.Context) (string, error) {
      		svid, err := source.FetchJWTSVID(ctx, jwtsvid.Params{Audience: audience})
      		if err != nil {
      			return "", err
      		}
      		return svid.Marshal(), nil
      	}

      	client := anthropic.NewClient(
      		option.WithFederationTokenProvider(fetchJWTSVID, option.FederationOptions{
      			FederationRuleID: os.Getenv("ANTHROPIC_FEDERATION_RULE_ID"),
      			OrganizationID:   os.Getenv("ANTHROPIC_ORGANIZATION_ID"),
      			ServiceAccountID: os.Getenv("ANTHROPIC_SERVICE_ACCOUNT_ID"),
      			WorkspaceID:      os.Getenv("ANTHROPIC_WORKSPACE_ID"),
      		}),
      	)

      	message, err := client.Messages.New(ctx, anthropic.MessageNewParams{
      		Model:     anthropic.ModelClaudeOpus5_6,
      		MaxTokens: 1024,
      		Messages: []anthropic.MessageParam{
      			anthropic.NewUserMessage(anthropic.NewTextBlock("Hello, Claude")),
      		},
      	})
      	if err != nil {
      		panic(err)
      	}
      	// Print the first text block of the response.
      	for _, block := range message.Content {
      		if textBlock, ok := block.AsAny().(anthropic.TextBlock); ok {
      			fmt.Println(textBlock.Text)
      			break
      		}
      	}
      }
      ```
    </CodeGroup>

    <Note>
      For languages without a sample here, you can fetch the JWT-SVID with your runtime’s SPIFFE Workload API client (or run `spire-agent api fetch jwt`), write it to a file, and refresh that file before the SVID expires. Then set `ANTHROPIC_IDENTITY_TOKEN_FILE` to that path, as in the file-based tab.
    </Note>
  </Tab>
</Tabs>
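
If you write the token file yourself instead of using spiffe-helper, the SDK could read it while a write is in progress. A common way to avoid that is to write a temporary file and rename it over the old one. This is a minimal sketch; `write_token_file` and the token value are hypothetical.

```python
import os
import tempfile


def write_token_file(path: str, token: str) -> None:
    """Hypothetical helper: replace the token file in a single rename."""
    # Use the same directory so the rename stays on one filesystem.
    directory = os.path.dirname(os.path.abspath(path))
    fd, tmp_path = tempfile.mkstemp(dir=directory)  # owner-only permissions
    try:
        with os.fdopen(fd, "w") as tmp_file:
            tmp_file.write(token)
        os.replace(tmp_path, path)  # readers see the old or the new token
    except BaseException:
        os.unlink(tmp_path)  # do not leave a partial token behind
        raise


with tempfile.TemporaryDirectory() as demo_dir:
    token_path = os.path.join(demo_dir, "token")
    write_token_file(token_path, "placeholder-jwt-svid")
    with open(token_path) as token_file:
        print(token_file.read())  # placeholder-jwt-svid
```

If the application runs as a different user than the writer, adjust the file’s permissions before the rename so the application can read it.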

## Verify the setup

Before integrating the SDK, fetch a JWT-SVID directly from SPIRE Agent and confirm the claims match what your federation rule expects. If you use a different SPIFFE implementation, fetch a JWT-SVID with its CLI or Workload API client and decode the payload the same way.

<Note>
  The Workload API attests the calling process. For a Kubernetes registration entry, run this command inside a pod that satisfies the entry’s selectors and has the agent socket mounted (for example, by using `kubectl exec`). On VMs and bare metal, run it as the user or process that matches the entry’s `unix:` selectors. Running from an unattested host shell returns `no identity issued`, which is the most common verify-step failure.
</Note>

```bash
spire-agent api fetch jwt \
  -audience https://api.anthropic.com \
  -socketPath /run/spire/sockets/agent.sock \
  -output json \
  | jq -r '.[0].svids[0].svid' \
  | jq -rR 'split(".")[1] | gsub("-";"+") | gsub("_";"/") | @base64d | fromjson'
```

The `-output json` flag returns the SVID response and bundle response as a two-element JSON array, so `jq -r '.[0].svids[0].svid'` extracts the bare token. If your SPIRE version has no `-output` flag, the command prints a labeled block instead. In that case, pipe the default output through `awk '/^[[:space:]]*eyJ/{print $1; exit}'` to extract the token line.

In the decoded payload, check that:

* `iss` is the OIDC Discovery Provider URL you registered
* `sub` is the workload’s SPIFFE ID
* `aud` contains `https://api.anthropic.com`

Then run the sample in [Acquire and use the token](https://platform.claude.com/docs/en/manage-claude/wif-providers/spiffe#acquire-and-use-the-token). A successful exchange returns an `access_token` starting with `sk-ant-oat01-`.

If the exchange fails with the opaque `401` `authentication_error` response (message `Authentication failed`), check the [authentication history page](https://platform.claude.com/keys/workload-identity?tab=history) in the Claude Console for the deny reason. Then see [Troubleshoot a failed exchange](https://platform.claude.com/docs/en/manage-claude/wif-reference#troubleshoot-a-failed-exchange). The most common SPIRE-side cause is a mismatch between SPIRE Server’s `jwt_issuer` and the URL you registered as the federation issuer.
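
If `jq` is not available in the workload’s image, the same claim checks can be scripted. This sketch decodes the payload without verifying the signature, so treat it as a debugging aid only. The helpers and the sample token are hypothetical.

```python
import base64
import json

AUDIENCE = "https://api.anthropic.com"


def decode_payload(token: str) -> dict:
    """Hypothetical helper: decode JWT claims. Does NOT verify the signature."""
    payload = token.split(".")[1]
    padded = payload + "=" * (-len(payload) % 4)  # restore base64url padding
    return json.loads(base64.urlsafe_b64decode(padded))


def claim_problems(claims: dict, issuer_url: str, spiffe_id: str) -> list[str]:
    """Hypothetical helper: name each claim that is missing or unexpected."""
    aud = claims.get("aud", [])
    audiences = [aud] if isinstance(aud, str) else aud
    checks = {
        "iss": claims.get("iss") == issuer_url,
        "sub": claims.get("sub") == spiffe_id,
        "aud": AUDIENCE in audiences,
        "iat": "iat" in claims,
    }
    return [name for name, ok in checks.items() if not ok]


# Placeholder token with no iss claim, as if jwt_issuer were unset.
spiffe_id = "spiffe://prod.example.com/ns/inference/sa/worker"
sample = {"sub": spiffe_id, "aud": [AUDIENCE], "iat": 1_700_000_000}
encoded = base64.urlsafe_b64encode(json.dumps(sample).encode()).decode().rstrip("=")
token = f"header.{encoded}.signature"

issuer_url = "https://oidc-discovery.prod.example.com"
print(claim_problems(decode_payload(token), issuer_url, spiffe_id))  # ['iss']
```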

## Scope your rule

SPIFFE ID path conventions are operator-defined, so the federation rule’s `subject_prefix` matcher should reflect the path scheme your registration entries use. Common schemes include `spiffe://<trust-domain>/ns/<namespace>/sa/<service-account>` (the default emitted by the `ClusterSPIFFEID` resource in spire-controller-manager) and `spiffe://<trust-domain>/host/<hostname>/<service>` for VM and bare-metal workloads.

<Warning>
  A `subject_prefix` of `spiffe://prod.example.com/*` matches every workload in the trust domain. Without an `audience` matcher, the rule also accepts JWT-SVIDs issued for any audience, including ones the workload requested for unrelated relying parties.
</Warning>

Lock the rule’s `match` block to the narrowest scope that fits your use case:

* **Pin to one workload:** Set `subject_prefix` to the full SPIFFE ID with no trailing `*`.
* **Always set an audience:** Require `audience` on the rule and configure spiffe-helper (or the Workload API call) with the same value so Anthropic rejects SVIDs issued for other relying parties.
* **Scope by path segment:** Use `spiffe://prod.example.com/ns/inference/*` to match every workload registered under a namespace. Create a separate rule and Anthropic service account for each namespace rather than widening one rule.
* **Register one issuer for each trust domain:** Each SPIRE trust domain has its own signing keys and OIDC Discovery Provider. Register each as a separate federation issuer and bind rules to the issuer that owns the SPIFFE IDs they match.
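
If you manage rules as code, some of these guidelines can be checked before a rule is submitted. The following is a minimal sketch with a hypothetical `lint_match` helper that covers only the `subject_prefix` and `audience` matchers.

```python
from urllib.parse import urlsplit


def lint_match(match: dict) -> list[str]:
    """Hypothetical helper: flag overly broad match blocks."""
    findings = []
    prefix = match.get("subject_prefix", "")
    if prefix.endswith("*"):
        if urlsplit(prefix).path in ("", "/*"):
            findings.append("matches the whole trust domain")
        elif not prefix.endswith("/*"):
            # ".../ns/inference*" would also match ".../ns/inference-dev/...".
            findings.append("wildcard is not on a path-segment boundary")
    if "audience" not in match:
        findings.append("no audience matcher")
    return findings


broad = {"subject_prefix": "spiffe://prod.example.com/*"}
scoped = {
    "subject_prefix": "spiffe://prod.example.com/ns/inference/*",
    "audience": "https://api.anthropic.com",
}

print(lint_match(broad))  # ['matches the whole trust domain', 'no audience matcher']
print(lint_match(scoped))  # []
```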

## Next steps

<CardGroup cols={2}>
  <Card title="Use WIF with Okta" icon="lock" href="https://platform.claude.com/docs/en/manage-claude/wif-providers/okta">
    Federate Okta service application identities to the Claude API with Workload Identity Federation.
  </Card>

  <Card title="Workload Identity Federation" icon="cloud" href="https://platform.claude.com/docs/en/manage-claude/workload-identity-federation">
    Authenticate workloads to the Claude API with short-lived identity tokens from your own identity provider.
  </Card>

  <Card title="WIF reference" icon="book" href="https://platform.claude.com/docs/en/manage-claude/wif-reference">
    Environment variables, validation rules, profile configuration, and error reference for Workload Identity Federation.
  </Card>

  <Card title="Use WIF with Kubernetes" icon="cube" href="https://platform.claude.com/docs/en/manage-claude/wif-providers/kubernetes">
    Authenticate to the Claude API from self-managed Kubernetes clusters using projected service account tokens.
  </Card>
</CardGroup>
